# Connect an authorization server
Source: https://claude.com/docs/claude-tag/admins/federated-access/authorization-server

Let Claude exchange a short-lived identity token for an access token from an OAuth 2.0 authorization server you run, then call your APIs with it. This page covers what your token endpoint receives, what it must check and return, and how to register it in the console.

> [!NOTE]
>
> Authorization servers are connected on the [**Federated agent access**](https://claude.ai/admin-settings/claude-tag/federated-cloud-access) page, under **Claude Tag** in the admin settings sidebar. Use its **Authorization servers** section. Connecting a server needs an organization Owner, or an admin with full Claude Tag management permission.

With an authorization server connection, Claude presents a short-lived identity token to an OAuth 2.0 authorization server you run, receives one of your access tokens in return, and calls your APIs with it. No long-lived credential for your systems is stored in Claude, and [Agent Proxy](/docs/claude-tag/concepts/agent-identity#agent-proxy) holds each access token only until it expires. The identity token names your organization and the [agent](/docs/claude-tag/concepts/agent-identity) making the request (Claude's identity in one Slack channel), and your server decides whether to issue a token for it. The identity token is based on the [Workload Authorization Grant draft specification](https://datatracker.ietf.org/doc/draft-carleton-workload-authz-grant/).

Choose this connection type, which the console labels **Authorization server**, when you run an authorization server that issues tokens for your APIs. If your own service will verify the identity token on every request instead, [connect a gateway](/docs/claude-tag/admins/federated-access/connect-a-gateway). If a vendor's API gave you a private key to sign assertions with (Salesforce, for example), use the [OAuth 2.0 JWT bearer](/docs/claude-tag/admins/connections/custom#oauth-2-0-jwt-bearer) credential type instead.

Two terms recur on this page. The **subject check** is what your server does to every identity token, confirming it belongs to your organization. The **connection check** is the probe the console runs when a gateway is connected; it doesn't run for token endpoints.

## Before you begin

* You're an organization Owner, or an admin with full Claude Tag management permission.
* Your authorization server's token endpoint is reachable from the internet over HTTPS at an address with a domain name, such as `https://auth.example.com/oauth2/token`. The console accepts an address that:
  * is at most 256 characters
  * may have a path, with no spaces or special characters in it
  * has no port number (the console drops `:443`), query, fragment, or sign-in details
  * isn't an IP address, a private-network name, an Anthropic-owned host, or a cloud token-exchange host
* The token endpoint is on a different host from the APIs Claude will call with the returned token, for example `auth.example.com` and `api.example.com`, or its address has a folder of its own, like `/oauth2` in `https://auth.example.com/oauth2/token`.
* Your server can reach `https://identity.anthropic.com` to fetch Anthropic's signing keys.
* Your organization has room for one more [gateway](/docs/claude-tag/admins/federated-access/connect-a-gateway). An organization can register up to 5, and an authorization server's audience address (its **Issuer URL** value, or its token endpoint when that field is empty) counts as one.
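
To catch address mistakes before you open the console, you can pre-check the token endpoint against the address rules above. This is a minimal sketch, not the console's validator. The `endpoint_problems` helper is hypothetical, and it doesn't test for special characters in the path, private-network names, Anthropic-owned hosts, or cloud token-exchange hosts.

```python
import ipaddress
from urllib.parse import urlsplit


def endpoint_problems(url: str) -> list[str]:
    """Return the address rules that url breaks (hypothetical pre-check)."""
    parts = urlsplit(url)
    host = parts.hostname or ""
    problems = []
    if len(url) > 256:
        problems.append("is longer than 256 characters")
    if parts.scheme != "https":
        problems.append("isn't HTTPS")
    if " " in parts.path:
        problems.append("has spaces in the path")
    try:
        # :443 passes because the console drops it.
        port_ok = parts.port in (None, 443)
    except ValueError:
        # urlsplit raises ValueError for a malformed port.
        port_ok = False
    if not port_ok:
        problems.append("has a port number")
    if "?" in url or "#" in url:
        problems.append("has a query or fragment")
    if "@" in parts.netloc:
        problems.append("has sign-in details")
    try:
        ipaddress.ip_address(host)
    except ValueError:
        # Not an IP address, so require something that looks like a domain name.
        if "." not in host:
            problems.append("has no domain name")
    else:
        problems.append("is an IP address")
    return problems


print(endpoint_problems("https://auth.example.com/oauth2/token"))  # []
```

An empty list means only that these checks passed; the console makes the final decision.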

## Copy the values from the console

1. In **Authorization servers**, click **Connect an authorization server**.
2. Enter your token endpoint in the **Token endpoint** field.
3. Enter your authorization server's issuer identifier in the **Issuer URL** field, or leave it empty if your server requires the token endpoint URL as the audience.
4. Copy the **Issuer**, **JWKS URL**, **Audience**, and **Subject prefix** rows from the **Set your authorization server to accept these values** card. The card also has a **Tenant ID for tokens** row, your organization ID, which the token carries in its `tenant` claim.
5. Click **Cancel**. You register the endpoint after configuring the server.

| Value | What to configure |
| :- | :- |
| Issuer | `https://identity.anthropic.com/agents`, matched exactly. The OpenID Connect (OIDC) discovery document is at `https://identity.anthropic.com/agents/.well-known/openid-configuration`. |
| JWKS URL | The JSON Web Key Set (JWKS) named by `jwks_uri` in the discovery document, `https://identity.anthropic.com/agents/jwks.json`. Accept ES256 only. Select the key by `kid`, and refetch the JWKS on an unknown `kid` before rejecting the token. |
| Audience | Your authorization server's issuer identifier, as you enter it in the **Issuer URL** field when you connect the server, for example `https://auth.example.com`. It must be an HTTPS URL on the same host as the token endpoint. If your server requires the token endpoint URL as the audience instead, leave **Issuer URL** empty and the audience is the token endpoint address as the console stores it (the host lowercased, a bare trailing slash dropped, the rest kept as entered). Either way, copy the **Audience** row into your verifier rather than typing it. The `aud` claim is a JSON array with one element. Accept only this exact value, not any address on your host. |
| Subject prefix | `wimse://identity.anthropic.com/org/<your organization ID>/agent/`. Every token's `sub` claim starts with this prefix and ends with one agent's ID; see the [subject](/docs/claude-tag/admins/federated-access/token-reference#subject) format. You can [copy a channel's full subject from its **Advanced** tab](/docs/claude-tag/admins/federated-access/token-reference#find-the-subject-for-a-channel). Agent IDs change, for example when a Slack channel is deleted and recreated. |
| Tenant | Your organization ID, the value between `/org/` and `/agent/` in the **Subject prefix**, carried in every token as the `tenant` claim. |
| Expiry | Tokens expire 10 minutes after they're issued. Check `exp`, allowing up to 60 seconds of clock skew. |
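
Most JWT libraries handle key selection for you, but the **JWKS URL** row is easier to check against your library's settings once you see the logic. The following is a minimal sketch, assuming you already decoded the token's header into a dictionary. `KeyCache` and `fetch_jwks` are hypothetical names, and the 5-second timeout is an assumption. It only picks the key; your library still verifies the signature with it.

```python
import json
from collections.abc import Callable
from urllib.request import urlopen

JWKS_URL = "https://identity.anthropic.com/agents/jwks.json"


def fetch_jwks() -> dict:
    """Download the current key set (hypothetical helper; the timeout is an assumption)."""
    with urlopen(JWKS_URL, timeout=5) as response:
        return json.load(response)


class KeyCache:
    """Hypothetical cache that selects a key by kid and refetches on an unknown kid."""

    def __init__(self, fetch: Callable[[], dict] = fetch_jwks) -> None:
        self._fetch = fetch
        self._keys: dict[str, dict] = {}

    def key_for(self, header: dict) -> dict:
        # Reject every other algorithm before looking at keys.
        if header.get("alg") != "ES256":
            raise ValueError("only ES256 is accepted")
        kid = header.get("kid")
        if not isinstance(kid, str):
            raise ValueError("the token header has no kid")
        if kid not in self._keys:
            # Unknown kid: the keys may have rotated, so refetch once before rejecting.
            self._keys = {k["kid"]: k for k in self._fetch()["keys"] if "kid" in k}
        if kid not in self._keys:
            raise ValueError("unknown kid")
        return self._keys[kid]
```

Because anyone on the internet can send your endpoint a token with a made-up `kid`, consider limiting how often a production server refetches.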

## Configure the authorization server

Claude sends a standard JWT bearer grant ([RFC 7523](https://www.rfc-editor.org/rfc/rfc7523)) to the token endpoint as an HTTPS `POST` with `Content-Type: application/x-www-form-urlencoded` and `Accept: application/json`. The form body contains these fields:

```text wrap theme={null}
grant_type=urn:ietf:params:oauth:grant-type:jwt-bearer&assertion=<identity token>[&resource=<resource>][&scope=<scopes>]
```

The `resource` ([RFC 8707](https://www.rfc-editor.org/rfc/rfc8707)) and `scope` fields are present only if you set them when connecting the server. No `client_id` or `client_secret` is sent. Register one client for Anthropic's issuer that accepts this grant without client authentication; the subject check is what keeps other organizations out. Redirects from the token endpoint aren't followed, and the exchange must complete within about 10 seconds.
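
If you write the token endpoint yourself, reading this form body could look like the following minimal sketch. `parse_grant`, the placeholder assertion, and the scope names are hypothetical. The error codes are the standard ones from RFC 6749, which also forbids sending a parameter more than once.

```python
from urllib.parse import parse_qs, urlencode

GRANT_TYPE = "urn:ietf:params:oauth:grant-type:jwt-bearer"


def parse_grant(body: str) -> dict[str, str]:
    """Hypothetical parser; a ValueError carries the OAuth error code to return."""
    fields = parse_qs(body)
    if any(len(values) != 1 for values in fields.values()):
        raise ValueError("invalid_request")  # a parameter was repeated
    form = {name: values[0] for name, values in fields.items()}
    if "grant_type" not in form:
        raise ValueError("invalid_request")
    if form["grant_type"] != GRANT_TYPE:
        raise ValueError("unsupported_grant_type")
    if "assertion" not in form:
        raise ValueError("invalid_request")
    # resource and scope are optional; no client credentials are expected.
    return form


# Placeholder values for illustration only.
body = urlencode({
    "grant_type": GRANT_TYPE,
    "assertion": "header.payload.signature",
    "resource": "https://api.example.com",
    "scope": "orders:read orders:list",
})
print(parse_grant(body)["scope"].split())  # ['orders:read', 'orders:list']
```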

Your server must:

* Verify the token with a standard JWT or OIDC library configured with the issuer, JWKS URL, audience, and expiry from [Copy the values from the console](#copy-the-values-from-the-console).
* Accept both `oauth-wag+jwt` and `JWT` as the token's `typ` header. Some libraries reject `oauth-wag+jwt` unless you configure them to allow it.
* Check the subject. This check is required because every organization's tokens come from the same issuer; see [Authorize on the subject](/docs/claude-tag/admins/federated-access/token-reference#authorize-on-the-subject). The console's connection check doesn't run for token endpoints, so nothing tests this check for you.
  * At minimum, reject every token whose `sub` doesn't start with your **Subject prefix**, or equivalently pin `iss` and reject every token whose `tenant` isn't your organization ID.
  * Where your use case allows, accept only the full subjects of your own agents. Before you add an agent to that list, check that its subject starts with your **Subject prefix**.
  * Update that list whenever an agent ID changes. The ID changes when a Slack channel is deleted and recreated, and it can also change when the channel is [shared with another workspace in your Enterprise Grid](/docs/claude-tag/admins/federated-access/token-reference#subject) or stops being shared.
* Decide what the agent may do, for example from the agent ID at the end of `sub`, and issue an access token for it. Tokens may carry additional opaque claims; ignore claims you don't recognize.
* Return `200` with a JSON body that contains `access_token`, `expires_in` in seconds, and optionally `token_type` (`Bearer`, compared without regard to case).
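
The claim checks and the success response above can be sketched as follows, assuming your JWT library has already verified the ES256 signature and decoded the header and claims. The organization ID, agent ID, function names, and 1-hour token lifetime are hypothetical; copy the real **Audience** and **Subject prefix** values from the console.

```python
import secrets

ISSUER = "https://identity.anthropic.com/agents"
AUDIENCE = "https://auth.example.com"  # copy from the Audience row
ORG_ID = "example-org-id"  # hypothetical organization ID
SUBJECT_PREFIX = f"wimse://identity.anthropic.com/org/{ORG_ID}/agent/"
ALLOWED_SUBJECTS = {SUBJECT_PREFIX + "example-agent-id"}  # hypothetical agent
CLOCK_SKEW_SECONDS = 60


def check_claims(header: dict, claims: dict, now: float) -> str:
    """Return the agent ID. Assumption: the signature was already verified."""
    if header.get("typ") not in ("oauth-wag+jwt", "JWT"):
        raise ValueError("unexpected typ")
    if claims.get("iss") != ISSUER:
        raise ValueError("wrong issuer")
    # aud is a one-element array and must match exactly.
    if claims.get("aud") != [AUDIENCE]:
        raise ValueError("wrong audience")
    exp = claims.get("exp")
    if not isinstance(exp, (int, float)) or now > exp + CLOCK_SKEW_SECONDS:
        raise ValueError("expired or missing exp")
    sub = claims.get("sub")
    # The subject check: keeps other organizations' tokens out.
    if not isinstance(sub, str) or not sub.startswith(SUBJECT_PREFIX):
        raise ValueError("subject is outside this organization")
    # The stricter option: accept only the full subjects of known agents.
    if sub not in ALLOWED_SUBJECTS:
        raise ValueError("agent is not on the allowlist")
    # Claims not read above are ignored.
    return sub[len(SUBJECT_PREFIX):]


def success_body() -> dict:
    """Build the 200 body; storing the token and its permissions is left out."""
    return {
        "access_token": secrets.token_urlsafe(32),
        "token_type": "Bearer",
        "expires_in": 3600,  # assumption: a 1-hour lifetime
    }
```

Since the console doesn't test the subject check, a unit test that passes `check_claims` a subject from another organization and expects a rejection is worth keeping.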

Each grant carries a fresh token with a new `jti`, so your server may reject a repeated `jti`.
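
One way to reject repeats is to remember each `jti` until its token could no longer pass the expiry check. This is a minimal in-memory sketch; `SeenTokens` is a hypothetical name, and it assumes a single server process handling one grant at a time.

```python
CLOCK_SKEW_SECONDS = 60


class SeenTokens:
    """Hypothetical replay check. Assumption: one process, no concurrent calls."""

    def __init__(self) -> None:
        self._keep_until: dict[str, float] = {}

    def first_use(self, jti: str, exp: float, now: float) -> bool:
        # Forget entries whose tokens the expiry check would now reject anyway.
        self._keep_until = {j: t for j, t in self._keep_until.items() if t >= now}
        if jti in self._keep_until:
            return False
        self._keep_until[jti] = exp + CLOCK_SKEW_SECONDS
        return True


seen = SeenTokens()
print(seen.first_use("example-jti", exp=600, now=10))  # True
print(seen.first_use("example-jti", exp=600, now=20))  # False
```

With several server instances, the same record would need to live in a shared store.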

Claude caches the access token when `expires_in` is between 5 minutes and 1 day, inclusive, and reuses it until about 5 minutes before it expires (for tokens shorter than 10 minutes, until half their lifetime has passed). The cache is per channel, so one channel's token is never used for another. Your server may still see more than one grant per channel within a token's lifetime. If `expires_in` is missing or outside that range, Claude performs a new exchange for every request to your APIs.
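
To choose an `expires_in`, it can help to estimate how long each token is reused. The sketch below models the caching rule as described here; it isn't Agent Proxy's code. `reuse_seconds` is a hypothetical name, and it treats "about 5 minutes" as exactly 300 seconds.

```python
from typing import Optional


def reuse_seconds(expires_in: Optional[float]) -> float:
    """Estimate how long a token is reused (hypothetical model of the rule)."""
    # Missing, under 5 minutes, or over 1 day: not cached at all.
    if expires_in is None or not 300 <= expires_in <= 86_400:
        return 0
    # Under 10 minutes: reused for half the lifetime.
    if expires_in < 600:
        return expires_in / 2
    # Assumption: "about 5 minutes before it expires" is exactly 300 seconds.
    return expires_in - 300


print(reuse_seconds(3600))  # 3300
print(reuse_seconds(400))  # 200.0
print(reuse_seconds(120))  # 0
```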

To refuse a grant, return a standard OAuth 2.0 error response, such as `400` with `{"error": "invalid_grant"}`. Any non-`2xx` status is a refusal. Claude reads only the `error` code and never shows `error_description` to anyone, so log the reason on your side. After a refusal, or any other failed exchange, the agent's request fails with an error, and Claude doesn't try the exchange again for a few seconds. A `Retry-After` header on a `429` or `503` response from your token endpoint extends that wait.

If one of your APIs answers `401`, or `403` with a `WWW-Authenticate: Bearer` challenge whose error is `invalid_token`, Claude drops the cached token (unless it was just issued) and performs a new exchange on the next request. A plain `403` doesn't trigger this.
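
The responses described above could be built as in this minimal, framework-neutral sketch. The function names, the logger name, and the `(status, headers, body)` tuple are hypothetical; adapt them to your server's own response type.

```python
import json
import logging

log = logging.getLogger("token-endpoint")  # hypothetical logger name

# Hypothetical response shape: status code, headers, body.
Response = tuple[int, dict[str, str], str]


def refuse_grant(reason: str) -> Response:
    """Token endpoint: refuse the grant and keep the reason in your own logs."""
    log.warning("grant refused: %s", reason)
    body = json.dumps({"error": "invalid_grant"})
    return 400, {"Content-Type": "application/json"}, body


def ask_to_wait(seconds: int) -> Response:
    """Token endpoint: lengthen the wait before the next exchange attempt."""
    return 503, {"Retry-After": str(seconds)}, ""


def reject_api_request(token_is_valid: bool) -> Response:
    """API: tell a bad token apart from a valid token without permission."""
    if not token_is_valid:
        # A 401 leads to a new exchange, unless the token was just issued.
        return 401, {"WWW-Authenticate": 'Bearer error="invalid_token"'}, ""
    # A plain 403 leaves the cached token in place.
    return 403, {}, ""
```

Answering a permission failure with a plain `403` avoids exchanges that would only return a token with the same permissions.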

## Register the endpoint and connect the server

**1. Open the Connect an authorization server dialog**

In **Authorization servers**, click **Connect an authorization server**.

**2. Enter the token endpoint**

In the **Token endpoint** field, enter the full address starting with `https://`, for example `https://auth.example.com/oauth2/token`. In the **Issuer URL** field, enter your authorization server's issuer identifier, the `iss` value it uses, for example `https://auth.example.com`. That value is the token's audience, and it must be an HTTPS URL on the same host as the token endpoint. Leave the field empty only if your server requires the token endpoint URL as the audience. Then the **Token endpoint** address is the audience. The **Audience** row of the card shows which one will be sent.
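
The way these two fields determine the audience can be sketched as follows. This models the rules on this page rather than the console's code: `expected_audience` is a hypothetical name, and reading "a bare trailing slash" as a path of exactly `/` is an assumption. Copy the **Audience** row into your verifier rather than computing the value.

```python
from urllib.parse import urlsplit


def expected_audience(token_endpoint: str, issuer_url: str = "") -> str:
    """Hypothetical model of which address becomes the audience."""
    endpoint = urlsplit(token_endpoint)
    if issuer_url:
        issuer = urlsplit(issuer_url)
        # hostname is lowercased by urlsplit, so this comparison ignores case.
        if issuer.scheme != "https" or issuer.hostname != endpoint.hostname:
            raise ValueError("issuer must be an HTTPS URL on the token endpoint's host")
        return issuer_url
    # Assumption: a "bare trailing slash" is a path of exactly "/".
    path = "" if endpoint.path == "/" else endpoint.path
    # Lowercased host without the port; the path is kept as entered.
    return f"https://{endpoint.hostname}{path}"


print(expected_audience("https://Auth.Example.com/OAuth2/token"))
# https://auth.example.com/OAuth2/token
```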

**3. Confirm the subject check and register**

Select the checkbox labeled **This authorization server checks that each token's subject belongs to your organization**. The **Register server** button stays disabled until you do. The checkbox is your confirmation that the server makes the subject check described under [Configure the authorization server](#configure-the-authorization-server); don't connect a server that doesn't. Then click **Register server**. The dialog notes that the automatic connection check doesn't run for token endpoints. The token's audience (your **Issuer URL** value, or the token endpoint if you left that field empty) is registered as a gateway with the check marked **Skipped**, and the dialog moves to its second step, where you choose the APIs and the bundle.

If you close the dialog at that point, the audience address stays registered and counts toward the 5-gateway limit. To continue later, click **Connect an authorization server** again, enter the same **Token endpoint** and **Issuer URL**, and select the checkbox again, which returns you to the dialog's second step. Don't use **Add to bundle** on that address's row in the **Gateways** table; that would connect the address as a gateway, after which the server can't be connected.

**4. Choose the APIs and the bundle**

Optionally enter a **Resource**, the API the returned token should be scoped to as an absolute URI (for example `https://api.example.com`), and a **Scope**, space-separated scopes to request.

In **Allowed API hosts**, add the hosts Claude may call with the returned token, for example `api.example.com`. A wildcard as the leftmost label matches any subdomain. An entry or wildcard can cover the token endpoint's host only when the endpoint's address has a folder of its own, like `/oauth2` in `https://auth.example.com/oauth2/token`. In that case, list the paths Claude may use, such as `/graphql`, under **Allowed API paths**. A listed path covers everything under it, and a path that overlaps the token endpoint's folder isn't allowed. List each path without a wildcard, because `*` matches only a literal `*`.

Then choose a bundle from the **Access bundle** list (or create one: click **New bundle** if the dialog shows it, enter a **Bundle name**, and click **Create bundle**) and click **Connect server**.

This creates a [connection](/docs/claude-tag/admins/add-connections) in that bundle, with the API hosts under **Allowed hosts**. Agent Proxy attaches the access token as an `Authorization: Bearer` header to Claude's requests to those hosts. A token endpoint can be connected once in your organization, in one bundle, and the connection applies wherever that bundle applies.

To limit the connection to certain paths later, set **Path prefixes** in its **Edit connection** dialog, as [Restrict by path or method](/docs/claude-tag/admins/add-connections#restrict-by-path-or-method) describes. If you listed **Allowed API paths**, these prefixes can't allow a path outside them, and `*` matches only a literal `*` there too.
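
The host and path rules in this step can be sketched as follows, which may help you check a list before entering it. This models the described behavior and isn't Agent Proxy's matcher. All function names are hypothetical. A host wildcard matches any subdomain, and an empty path list sets no limit.

```python
def host_allowed(host: str, entries: list[str]) -> bool:
    """Match a host against Allowed API hosts entries (hypothetical model)."""
    host = host.lower()
    for entry in (e.lower() for e in entries):
        if entry.startswith("*."):
            # A wildcard as the leftmost label matches any subdomain.
            if host.endswith(entry[1:]):
                return True
        elif host == entry:
            return True
    return False


def covers(prefix: str, path: str) -> bool:
    """A listed path covers itself and everything under it; * is a literal character."""
    prefix = prefix.rstrip("/")
    return path == prefix or path.startswith(prefix + "/")


def overlaps(path: str, token_folder: str) -> bool:
    """True when a listed path overlaps the token endpoint's folder."""
    return covers(path, token_folder) or covers(token_folder, path)


def path_allowed(path: str, api_paths: list[str], prefixes: list[str]) -> bool:
    """Both lists must allow the path. An empty list sets no limit."""
    in_api_paths = not api_paths or any(covers(p, path) for p in api_paths)
    in_prefixes = not prefixes or any(path.startswith(p) for p in prefixes)
    return in_api_paths and in_prefixes


print(host_allowed("api.example.com", ["*.example.com"]))  # True
print(covers("/*", "/graphql"))  # False
print(overlaps("/oauth2/introspect", "/oauth2"))  # True
print(path_allowed("/orders", ["/graphql"], ["/orders"]))  # False
```

The last line shows why a path prefix can't widen **Allowed API paths**: the request must satisfy both lists.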

The **Authorization servers** table lists each server by its **Token endpoint**, with its audience if you entered an **Issuer URL**, its **Access bundle**, its **Allowed hosts**, when it was **Added**, and a **Remove** action. The audience address also appears in the **Gateways** table with its check marked **Skipped** and a note that a connected authorization server uses it.

## Let agents use the APIs

Claude uses the connection in the channels where its bundle applies, within the [limits for channels with guests and Slack Connect channels](/docs/claude-tag/admins/federated-access/limits#channels-with-guests-and-slack-connect-channels). A bundle you created in the connect dialog applies nowhere until you choose where it applies; see [Manage federated connections on the Connectors tab](/docs/claude-tag/admins/federated-access/overview#manage-federated-connections-on-the-connectors-tab).

Claude also needs to know what the APIs are for. Add a line like this to the scope's [custom instructions](/docs/claude-tag/admins/attach-to-scope#add-custom-instructions):

```text wrap theme={null}
The internal orders API is at https://api.example.com; see GET /openapi.json for what it offers. Authentication is already set up.
```

The exchange happens in Agent Proxy, outside Claude's sandbox, so Claude can't perform it itself.

New threads pick up the connection on their own. In a thread already running, ask Claude to use the API and name its host. If Claude still can't, send [`@Claude !restart`](/docs/claude-tag/users/commands#restart-a-stuck-or-wrong-context-session) in that thread. Claude then continues from a fresh session with your organization's current configuration.

## Verify the connection

[Federated connections](/docs/claude-tag/admins/federated-access/limits#where-federated-connections-work) work only in agent sessions, such as a Slack channel. A test from a personal session, such as a direct message with `@Claude`, won't work.

In a channel where the connection applies, start a new thread and ask Claude to make a small read:

```text wrap theme={null}
@Claude call GET /openapi.json on https://api.example.com and tell me what the API offers.
```

Then check your authorization server's logs for a JWT bearer grant whose token's subject starts with your **Subject prefix**, and your API's logs for a request carrying the access token the server issued. If the grant was refused, look for the reason in your server's logs; Claude sees only that the request failed. See [Troubleshoot federated agent access](/docs/claude-tag/admins/federated-access/troubleshooting) for the errors Claude shows.

## Remove the server

Before you remove a server you plan to connect again, collect its values and check its bundle as [Change the allowed API paths or scope](#change-the-allowed-api-paths-or-scope) describes. The console doesn't show some of the values, and the **Access bundle** list may not offer the server's bundle.

In the **Authorization servers** table, click **Remove** in the server's row, then **Remove server** in the confirmation. Claude stops using the connection within about a minute, in existing threads as well as new ones, and the connection is removed from its bundle. An access token your server already issued stays valid with your server until it expires, and Agent Proxy discards it with the connection. The audience address stays registered as a gateway, so to free its place in the limit, also click **Remove** in that address's row of the **Gateways** table. To change the address, do both removals, then connect the server again with the new address.

### Change the allowed API paths or scope

To change the **Resource**, **Scope**, or **Allowed API paths** of a connected server, remove the server and connect it again. The new connection has no **Methods** or **Path prefixes** limits until you set them again.

If you entered `/*` as a path, first look under **Path prefixes** in the connection's [**Edit connection** dialog](/docs/claude-tag/admins/federated-access/overview#manage-federated-connections-on-the-connectors-tab). If it's there, delete it and save. **Allowed API paths** can hold a `/*` too, and the console doesn't show that list. To change it, follow the numbered steps in this section, which collect the server's values before you remove it.

The **Access bundle** list doesn't offer every bundle. For example, it leaves out the **Organization** bundle and the bundles Claude Tag makes for one channel, workspace, or connector. A server in such a bundle has to go into another bundle when you connect it again. That changes the [`profile_id`](/docs/claude-tag/admins/federated-access/token-reference#claims) in its tokens and can change where the connection applies.

1. Collect the values to enter again:
   * **From your own records**: the **Resource**, **Scope**, and **Allowed API paths**, which the console doesn't show
   * **From the server's row in the Authorization servers table**: the token endpoint, access bundle, allowed hosts, and the audience if the row shows one
   * **From the connection's Edit connection dialog**, which you open as [Manage federated connections on the Connectors tab](/docs/claude-tag/admins/federated-access/overview#manage-federated-connections-on-the-connectors-tab) describes: any **Methods** and **Path prefixes** limits
   * **From the connection's row in the connector's Access from table**, described under [Manage federated connections on the Connectors tab](/docs/claude-tag/admins/federated-access/overview#manage-federated-connections-on-the-connectors-tab): where the connection applies
2. Check whether you can choose the server's bundle again. On the **Federated agent access** page, click **Connect an AWS role** in **Cloud roles**, because that dialog offers the same bundles. Look for the server's bundle in the **Access bundle** list, then click **Cancel**. If the bundle isn't listed, or the dialog shows no list, the server has to go into another bundle.
3. In the server's row, click **Remove**, then **Remove server** in the confirmation.
4. [Connect the server again](#register-the-endpoint-and-connect-the-server) with the same **Token endpoint**. In the **Issuer URL** field, enter the audience you copied, or leave the field empty if the row showed none. Enter the other values you collected, with any changes. Then choose the bundle and click **Connect server**:
   * **If the Access bundle list offers the server's bundle**: choose that bundle, which keeps the `profile_id` the same. Once you click **Connect server**, Claude can use the connection in that bundle's places without **Methods** or **Path prefixes** limits, so do step 5 right away.
   * **If the list doesn't offer it, or the dialog shows no list**: create a bundle for this server alone. In an existing bundle, the connection would reach the places where that bundle already applies, and any place you add would get everything else in the bundle.
5. In the new connection's **Edit connection** dialog, set any limits you noted. If you set **Path prefixes**, make sure they also cover each path you added to **Allowed API paths**.
6. If you created a bundle, [choose where it applies](/docs/claude-tag/admins/federated-access/overview#manage-federated-connections-on-the-connectors-tab), adding only the places you noted in step 1.

## Common errors

Five messages come up while connecting:

* **"The issuer URL must be an https URL on the same host as the token endpoint. Leave it empty to use the token endpoint as the audience."**: the **Issuer URL** value is not an HTTPS URL on the token endpoint's host. Enter the issuer identifier your server uses there, or clear the field.
* **"This token endpoint is already connected in the bundle"**: the server already has its one connection. Apply that bundle where you need the server instead; see [Manage federated connections on the Connectors tab](/docs/claude-tag/admins/federated-access/overview#manage-federated-connections-on-the-connectors-tab).
* **"This organization has reached its limit of 5 registered gateways, which includes token endpoints"**: remove an unused row from the **Gateways** table first.
* **"The allowed hosts can't include the token endpoint's host"**: an **Allowed API hosts** entry, or a wildcard in it, covers the token endpoint's host, and the endpoint's address has no folder of its own. Put the token endpoint on a different host from the APIs, or use a token endpoint address with a folder of its own, like `/oauth2` in `https://auth.example.com/oauth2/token`.
* **"That address is already connected as a gateway. Enter your authorization server's own addresses, or remove the gateway first."**: the token endpoint, or the **Issuer URL** value, is the address of a gateway connected in one of your bundles. Enter the server's own addresses, or delete that gateway's connection from its bundle first, as [Manage federated connections on the Connectors tab](/docs/claude-tag/admins/federated-access/overview#manage-federated-connections-on-the-connectors-tab) describes.

For other dialog messages, see [Troubleshoot federated agent access](/docs/claude-tag/admins/federated-access/troubleshooting).

If Claude reports HTTP 403 with a reason that starts with [`request blocked: federated connections work only in agent sessions`](/docs/claude-tag/admins/federated-access/troubleshooting#request-blocked-federated-connections-work-only-in-agent-sessions), the request came from a personal session, such as a direct message with `@Claude`. A personal session runs under a person's own account. [Federated connections](/docs/claude-tag/admins/federated-access/limits#where-federated-connections-work) work only in agent sessions, so test again from a new thread in a Slack channel where the connection [applies](/docs/claude-tag/admins/attach-to-scope#how-scopes-inherit).

## Related resources

* [Give Claude access](/docs/claude-tag/admins/add-connections): the bundle and connection model
* [Attach a bundle to a scope](/docs/claude-tag/admins/attach-to-scope): where a connection applies
* [Identity token reference](/docs/claude-tag/admins/federated-access/token-reference): every claim in the token, lifetimes, and key rotation
* [Connect a gateway](/docs/claude-tag/admins/federated-access/connect-a-gateway): the alternative where your own service verifies the token on every request
* [Troubleshoot federated agent access](/docs/claude-tag/admins/federated-access/troubleshooting): console and runtime errors for every connection type