# Connect an AWS role
Source: https://claude.com/docs/claude-tag/admins/federated-access/aws

Let Claude sign in to an IAM role in your AWS account with a short-lived identity token instead of stored access keys. Covers the identity provider and trust policy to create in AWS, how to connect the role in the console, and how to verify the connection in CloudTrail.

> [!NOTE]
>
> Connect AWS roles in the **Cloud roles** section of the [**Federated agent access**](https://claude.ai/admin-settings/claude-tag/federated-cloud-access) page, under **Claude Tag** in the admin settings sidebar. Only an organization Owner, or an admin with full Claude Tag management permission, can connect a role.

With an AWS role connection, Claude signs in to an IAM role in your AWS account with a short-lived identity token and calls AWS with the role's permissions. No access key is stored in Claude. The token names your organization and the [agent](/docs/claude-tag/concepts/agent-identity) making the request (Claude's identity in one Slack channel), and your role's trust policy decides which tokens to accept. If someone else manages your AWS account, give them the values from the console and the trust policy below. The console steps require an organization Owner or a [Claude Tag admin](/docs/claude-tag/admins/restrict-access#delegate-claude-tag-administration).

## Before you begin

* You're an organization Owner, or an admin with full Claude Tag management permission.
* You can create an IAM identity provider and an IAM role in an AWS account in the standard AWS partition. Roles in AWS GovCloud (US) and AWS China can't be connected.
* You know which AWS service hosts Claude will call, for example `s3.us-west-2.amazonaws.com` and `*.s3.us-west-2.amazonaws.com` for S3 in one region.

## Copy the values from the console

In **Cloud roles**, click **Connect an AWS role** and copy the **Issuer**, **Audience**, and **Subject prefix** rows from the **Set the role's trust policy to accept these values** card. The card also has a **Tenant ID for tokens** row, which shows your organization ID, and a **StringLike sub** row, which shows your **Subject prefix** followed by `*`. That last value is the one the trust policy's `StringLike` condition takes. Then click **Cancel**; you connect the role after creating it in AWS.

| Value | What it is |
| :- | :- |
| Issuer | `https://identity.anthropic.com/agents`. The URL of the identity provider you create in AWS, including the `/agents` path. |
| Audience | `sts.amazonaws.com`. The same for every organization, so it can't identify yours. |
| Subject prefix | `wimse://identity.anthropic.com/org/<your organization ID>/agent/`. Every token's subject starts with this prefix and ends with one agent's ID. The trust policy must require at least this prefix. |
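
The sketch below shows how a subject splits into your prefix and an agent ID, following the format in the table. It reuses the sample organization ID from this page. The function names, the agent IDs, and `org_other` are hypothetical, and the console's **Subject prefix** row remains the value to copy.

```python
from typing import Optional


def subject_prefix(org_id: str) -> str:
    """Build the Subject prefix for an organization ID (hypothetical helper)."""
    return f"wimse://identity.anthropic.com/org/{org_id}/agent/"


def agent_id(subject: str, org_id: str) -> Optional[str]:
    """Return the agent ID if the subject is under this organization's prefix."""
    prefix = subject_prefix(org_id)
    if not subject.startswith(prefix):
        return None  # The subject belongs to a different organization.
    return subject[len(prefix):] or None  # The bare prefix names no agent.


ORG_ID = "org_01Hx7rQkPzT9sN3mVbJw2eYd"  # Sample organization ID from this page.

# Assumption: "agent-a", "agent-b", and "org_other" are made-up IDs.
print(agent_id(subject_prefix(ORG_ID) + "agent-a", ORG_ID))       # agent-a
print(agent_id(subject_prefix("org_other") + "agent-b", ORG_ID))  # None
```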

## Create the identity provider and role in AWS

**1. Create the IAM identity provider**

In the AWS account that owns the role, create an IAM OpenID Connect (OIDC) identity provider with the provider URL `https://identity.anthropic.com/agents` and the audience `sts.amazonaws.com`. Include the `/agents` path. A provider created with the bare hostname, or with any other path, makes every sign-in fail later with an invalid-token or provider error from AWS. You don't need to supply a certificate thumbprint, because AWS verifies the provider's certificate itself.

To confirm the provider, run `aws iam get-open-id-connect-provider --open-id-connect-provider-arn <provider ARN>` and check that `Url` is `identity.anthropic.com/agents` (AWS stores the URL without `https://`) and `ClientIDList` contains `sts.amazonaws.com`.
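
As a minimal sketch, the script below prints an AWS CLI command that creates the provider, then applies both checks to the JSON that `get-open-id-connect-provider` returns. It assumes the CLI's JSON output format. The `provider_problems` helper is hypothetical, and the sample output is made up and trimmed to the two fields that matter.

```python
import json
import shlex

ISSUER = "https://identity.anthropic.com/agents"
AUDIENCE = "sts.amazonaws.com"

# Print the command for review instead of running it.
CREATE_COMMAND = [
    "aws", "iam", "create-open-id-connect-provider",
    "--url", ISSUER,
    "--client-id-list", AUDIENCE,
]
print(shlex.join(CREATE_COMMAND))


def provider_problems(cli_output: str) -> list:
    """Return what's wrong with the provider, or [] (hypothetical helper)."""
    provider = json.loads(cli_output)
    expected_url = ISSUER[len("https://"):]  # AWS stores the URL without the scheme.
    problems = []
    if provider.get("Url") != expected_url:
        problems.append(f"Url should be {expected_url}")
    if AUDIENCE not in provider.get("ClientIDList", []):
        problems.append(f"ClientIDList should contain {AUDIENCE}")
    return problems


# Assumption: made-up output for a provider created without the /agents path.
sample = '{"Url": "identity.anthropic.com", "ClientIDList": ["sts.amazonaws.com"]}'
print(provider_problems(sample))  # ['Url should be identity.anthropic.com/agents']
```

Older AWS CLI versions may still require `--thumbprint-list`. If yours does, update the CLI or create the provider in the IAM console.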

**2. Create the role with this trust policy**

Create an IAM role with the trust policy below. Replace the account ID with yours (the rest of the provider ARN is the same for every account), and replace the `sub` value with your **Subject prefix** followed by `*`.

```json theme={null}
{
  "Version": "2012-10-17",
  "Statement": [
    {
      "Effect": "Allow",
      "Principal": {
        "Federated": "arn:aws:iam::123456789012:oidc-provider/identity.anthropic.com/agents"
      },
      "Action": "sts:AssumeRoleWithWebIdentity",
      "Condition": {
        "StringEquals": {
          "identity.anthropic.com/agents:aud": "sts.amazonaws.com"
        },
        "StringLike": {
          "identity.anthropic.com/agents:sub": "wimse://identity.anthropic.com/org/org_01Hx7rQkPzT9sN3mVbJw2eYd/agent/*"
        }
      }
    }
  ]
}
```

Keep both conditions. Because every organization's tokens come from the same issuer with the same audience, the `sub` condition is the only thing that limits the role to your organization; see [Authorize on the subject](/docs/claude-tag/admins/federated-access/token-reference#authorize-on-the-subject). The wildcard replaces only the agent ID at the end. Never put a wildcard before `/agent/`, because it could match another organization's ID. `StringEquals` compares the whole subject and doesn't expand `*`, so it never matches the prefix; keep the prefix condition under `StringLike`. Both condition keys start with `identity.anthropic.com/agents:` (the issuer without `https://`).
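
To see why the wildcard's position matters, here is a rough model of `StringLike` matching, assuming `*` matches any run of characters and `?` matches one. It approximates IAM's evaluation and doesn't replace it. The `string_like` helper, the agent IDs, and `org_other` are hypothetical.

```python
import re


def string_like(pattern: str, value: str) -> bool:
    """Approximate IAM StringLike: * matches any run, ? matches one character."""
    regex = "".join(
        ".*" if ch == "*" else "." if ch == "?" else re.escape(ch) for ch in pattern
    )
    return re.fullmatch(regex, value, re.DOTALL) is not None


BASE = "wimse://identity.anthropic.com/org/"
# Assumption: "agent-a", "agent-b", and "org_other" are made-up IDs.
ours = BASE + "org_01Hx7rQkPzT9sN3mVbJw2eYd/agent/agent-a"
theirs = BASE + "org_other/agent/agent-b"

safe = BASE + "org_01Hx7rQkPzT9sN3mVbJw2eYd/agent/*"  # Wildcard covers the agent ID only.
unsafe = BASE + "*/agent/*"                           # Wildcard also covers the organization ID.

print(string_like(safe, ours), string_like(safe, theirs))      # True False
print(string_like(unsafe, ours), string_like(unsafe, theirs))  # True True
print(safe == ours)  # False: an exact comparison treats * as a literal character.
```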

The prefix condition is the minimum, and it admits every agent in your organization. Where your use case allows, pin the role to specific agents instead, which is the strongest form: use `StringEquals` on `identity.anthropic.com/agents:sub` with one full subject, or a JSON array of full subjects. [Copy a channel's subject from its **Advanced** tab](/docs/claude-tag/admins/federated-access/token-reference#find-the-subject-for-a-channel). If the tab doesn't show one, find it in CloudTrail after a first sign-in under the prefix condition. Before you add a subject to the policy, check that it starts with your **Subject prefix**.

A channel's agent ID changes when the Slack channel is deleted and recreated. It can also change when the channel is [shared with another workspace in your Enterprise Grid](/docs/claude-tag/admins/federated-access/token-reference#subject) or stops being shared. Whenever the ID changes, update the policy.
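
One way to produce the pinned form is sketched below. It builds the trust policy with exact subjects and refuses any subject outside your prefix. The `pinned_trust_policy` helper and the agent IDs are hypothetical; the account and organization IDs are the samples from this page.

```python
import json

PROVIDER = "identity.anthropic.com/agents"


def pinned_trust_policy(account_id: str, prefix: str, subjects: list) -> dict:
    """Build a trust policy that accepts only these subjects (hypothetical helper)."""
    if not subjects:
        raise ValueError("list at least one subject")
    for subject in subjects:
        # Each entry must be a full subject under your prefix, with no wildcard.
        if not subject.startswith(prefix) or subject == prefix or "*" in subject:
            raise ValueError(f"not a full subject under your prefix: {subject}")
    return {
        "Version": "2012-10-17",
        "Statement": [{
            "Effect": "Allow",
            "Principal": {
                "Federated": f"arn:aws:iam::{account_id}:oidc-provider/{PROVIDER}"
            },
            "Action": "sts:AssumeRoleWithWebIdentity",
            # Both keys share one StringEquals block.
            "Condition": {"StringEquals": {
                f"{PROVIDER}:aud": "sts.amazonaws.com",
                f"{PROVIDER}:sub": list(subjects),
            }},
        }],
    }


PREFIX = "wimse://identity.anthropic.com/org/org_01Hx7rQkPzT9sN3mVbJw2eYd/agent/"
# Assumption: "agent-a" and "agent-b" are made-up agent IDs.
policy = pinned_trust_policy(
    "123456789012", PREFIX, [PREFIX + "agent-a", PREFIX + "agent-b"]
)
print(json.dumps(policy, indent=2))
```

To apply the result to an existing role, save it to a file (here, a hypothetical `trust-policy.json`) and run `aws iam update-assume-role-policy --role-name ClaudeTag --policy-document file://trust-policy.json`.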

A policy that lists exact subjects [refuses each new agent](/docs/claude-tag/admins/federated-access/troubleshooting#a-connection-works-in-one-channel-but-not-in-a-new-one) until you add its subject. A new channel gets its own agent, except in cases such as a public channel shared across workspaces in your Enterprise Grid. Each group DM also gets its own agent, and so does each [direct message from a member without a Claude account](/docs/claude-tag/admins/restrict-access#direct-messages-from-members-without-a-claude-account).

After a public channel is shared inside your Enterprise Grid, [other sessions can use its agent ID](/docs/claude-tag/admins/federated-access/token-reference#subject), such as sessions in other public channels shared the same way. A trust policy pinned to that agent's subject accepts tokens from all of those sessions.

**3. Attach permissions**

Attach a least-privilege permissions policy to the role for the work Claude will do. The check under [Verify the connection](#verify-the-connection) needs no permissions. Each sign-in gives Claude temporary credentials that last 1 hour, the AWS default. Claude doesn't ask for a different length, and the role's maximum session duration setting doesn't change this.
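
For example, assuming Claude only needs to list and read one S3 bucket, a permissions policy might look like the sketch below. It uses the `example-reports` bucket named elsewhere on this page, and the `s3_read_policy` helper is hypothetical. A bucket encrypted with a KMS key may need more permissions.

```python
import json


def s3_read_policy(bucket: str) -> dict:
    """Build a read-only policy for one bucket (hypothetical helper)."""
    bucket_arn = f"arn:aws:s3:::{bucket}"
    return {
        "Version": "2012-10-17",
        "Statement": [
            # Listing applies to the bucket itself.
            {"Effect": "Allow", "Action": "s3:ListBucket", "Resource": bucket_arn},
            # Reading applies to the objects in the bucket.
            {"Effect": "Allow", "Action": "s3:GetObject", "Resource": f"{bucket_arn}/*"},
        ],
    }


# Assumption: read-only access to this one bucket is all the work requires.
print(json.dumps(s3_read_policy("example-reports"), indent=2))
```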

To cut off access before the credentials expire, follow these steps in order:

1. Stop new sign-ins. Either change the role's trust policy so that it doesn't accept Claude's tokens, or remove the connection. To remove the connection, click **Remove** in the role's row of the **Cloud roles** table, then **Remove role**.
2. Wait about a minute for either change to take effect. Then, in IAM, use the role's **Revoke active sessions** option. If you revoke the sessions without stopping new sign-ins, Claude signs in again and gets new credentials.
3. Allow a few minutes for CloudTrail to record new events. Then look in the US East (N. Virginia) region or a multi-region trail for an `AssumeRoleWithWebIdentity` event on the role that succeeded after you revoked the sessions. If you find one, check that step 1 stopped new sign-ins, then revoke the sessions again.
4. If the role can assume other roles and the connection allowed an STS host, including through `*.amazonaws.com`, revoke those roles' sessions too. Revoking a role's sessions affects everyone who uses that role.
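
The CloudTrail check in step 3 can be sketched as a filter over the JSON from `aws cloudtrail lookup-events`. The sketch assumes each event's `CloudTrailEvent` field holds the record as a JSON string and that only failed calls carry an `errorCode`. The `sign_ins_after` helper is hypothetical, and the sample records are made up.

```python
import json
from datetime import datetime, timezone

# Fetch real input with:
#   aws cloudtrail lookup-events --region us-east-1 \
#     --lookup-attributes AttributeKey=EventName,AttributeValue=AssumeRoleWithWebIdentity


def sign_ins_after(lookup_output: str, role_arn: str, revoked_at: datetime) -> list:
    """Return times of successful sign-ins after the revocation (hypothetical helper)."""
    times = []
    for item in json.loads(lookup_output)["Events"]:
        record = json.loads(item["CloudTrailEvent"])
        when = datetime.strptime(record["eventTime"], "%Y-%m-%dT%H:%M:%SZ")
        when = when.replace(tzinfo=timezone.utc)
        params = record.get("requestParameters") or {}
        succeeded = "errorCode" not in record  # Assumption: no errorCode means success.
        if params.get("roleArn") == role_arn and succeeded and when > revoked_at:
            times.append(record["eventTime"])
    return times


ROLE = "arn:aws:iam::123456789012:role/ClaudeTag"
# Assumption: made-up records, trimmed to the fields read above.
records = [
    {"eventTime": "2025-01-15T11:50:00Z", "requestParameters": {"roleArn": ROLE}},
    {"eventTime": "2025-01-15T12:05:00Z", "requestParameters": {"roleArn": ROLE},
     "errorCode": "AccessDenied"},
    {"eventTime": "2025-01-15T12:10:00Z", "requestParameters": {"roleArn": ROLE}},
]
sample = json.dumps({"Events": [{"CloudTrailEvent": json.dumps(r)} for r in records]})
revoked = datetime(2025, 1, 15, 12, 0, tzinfo=timezone.utc)
print(sign_ins_after(sample, ROLE, revoked))  # ['2025-01-15T12:10:00Z']
```

Any result means a sign-in got through after the revocation, so recheck step 1 and revoke again.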

## Connect the role in the console

**1. Open the Connect an AWS role dialog**

In **Cloud roles**, click **Connect an AWS role**.

**2. Enter the role ARN**

In the **Role ARN** field, enter the role's ARN, for example `arn:aws:iam::123456789012:role/ClaudeTag`. The role's name is used as the connection's name.
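
If someone else sends you the ARN, a quick check like the sketch below can catch a malformed value or an unsupported partition before you paste it. The `role_name` helper is hypothetical and may be stricter or looser than the dialog's own validation.

```python
import re

# Partition, 12-digit account ID, optional path, then the role name.
ROLE_ARN = re.compile(
    r"arn:([a-z-]+):iam::\d{12}:role/(?:\S*/)?([\w+=,.@-]{1,64})", re.ASCII
)


def role_name(arn: str) -> str:
    """Return the role name, or raise ValueError (hypothetical helper)."""
    match = ROLE_ARN.fullmatch(arn)
    if match is None:
        raise ValueError("not an IAM role ARN")
    partition, name = match.groups()
    if partition != "aws":  # GovCloud (aws-us-gov) and China (aws-cn) can't be connected.
        raise ValueError(f"unsupported partition: {partition}")
    return name


print(role_name("arn:aws:iam::123456789012:role/ClaudeTag"))  # ClaudeTag
```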

**3. Add the allowed AWS hosts**

In the **Allowed AWS hosts** field, enter the hosts Claude needs, plus `sts.amazonaws.com` for the [first verification](#verify-the-connection). Every host must end in `.amazonaws.com`. AWS hosts serve every AWS account, so read [Shared cloud hosts](/docs/claude-tag/admins/federated-access/limits#shared-cloud-hosts) before you choose them. The sign-in itself goes to the AWS Security Token Service (STS) from Anthropic's side and doesn't need an entry here.

You can change the list later from the connection's [**Edit connection** dialog](/docs/claude-tag/admins/add-connections#set-allowed-websites), which you open from the connection's row on the **Claude's connectors** tab; see [Manage federated connections on the Connectors tab](/docs/claude-tag/admins/federated-access/overview#manage-federated-connections-on-the-connectors-tab).

A wildcard covers subdomains only: `*.s3.us-west-2.amazonaws.com` matches `example-reports.s3.us-west-2.amazonaws.com` but not `s3.us-west-2.amazonaws.com`. The AWS CLI and SDKs use both forms for S3, so list both the plain host and the wildcard for each region. For `us-east-1`, also list `*.s3.amazonaws.com`, the older global S3 address that some tools still use there.
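
The sketch below lists the S3 entries for a region and models the wildcard rule. Both helpers are hypothetical.

```python
def s3_hosts(region: str) -> list:
    """Return the S3 entries to allow for one region (hypothetical helper)."""
    hosts = [f"s3.{region}.amazonaws.com", f"*.s3.{region}.amazonaws.com"]
    if region == "us-east-1":
        hosts.append("*.s3.amazonaws.com")  # Older global S3 address.
    return hosts


def host_allowed(host: str, allowed: list) -> bool:
    """Model the allowlist match (hypothetical helper)."""
    for entry in allowed:
        if entry.startswith("*."):
            # Keeping the leading dot excludes the plain host.
            if host.endswith(entry[1:]):
                return True
        elif host == entry:
            return True
    return False


wildcard_only = ["*.s3.us-west-2.amazonaws.com"]
print(host_allowed("example-reports.s3.us-west-2.amazonaws.com", wildcard_only))  # True
print(host_allowed("s3.us-west-2.amazonaws.com", wildcard_only))                  # False
print(host_allowed("s3.us-west-2.amazonaws.com", s3_hosts("us-west-2")))          # True
```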

**4. Confirm the trust policy**

Select the checkbox labeled **The role's trust policy requires the subject prefix shown above**. The **Connect role** button stays disabled until you do. Select it only if the trust policy pins `sub` to one or more full subjects under your **Subject prefix**, or to your prefix followed by `*` under `StringLike`, as described under [Create the identity provider and role in AWS](#create-the-identity-provider-and-role-in-aws).
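
Before you select the checkbox, you can test the policy against those two accepted forms. This is a minimal sketch with hypothetical helper names. It reads only the `Allow` statements that name the provider, compares keys case-sensitively, and doesn't replace a review of the whole policy.

```python
PROVIDER = "identity.anthropic.com/agents"
SUB_KEY = f"{PROVIDER}:sub"

# Fetch the real policy with:
#   aws iam get-role --role-name ClaudeTag --query Role.AssumeRolePolicyDocument


def as_list(value) -> list:
    """IAM accepts a single value or an array; normalize to a list."""
    return value if isinstance(value, list) else [value]


def trusts_provider(statement: dict) -> bool:
    """True for an Allow statement whose federated principal is the provider."""
    principal = statement.get("Principal")
    federated = principal.get("Federated", []) if isinstance(principal, dict) else []
    return statement.get("Effect") == "Allow" and any(
        arn.endswith(f"oidc-provider/{PROVIDER}") for arn in as_list(federated)
    )


def pins_subject(statement: dict, prefix: str) -> bool:
    """True if sub is limited to full subjects or to the prefix followed by *."""
    condition = statement.get("Condition", {})
    exact = as_list(condition.get("StringEquals", {}).get(SUB_KEY, []))
    like = as_list(condition.get("StringLike", {}).get(SUB_KEY, []))
    exact_ok = bool(exact) and all(
        s.startswith(prefix) and s != prefix and "*" not in s for s in exact
    )
    like_ok = bool(like) and all(s == prefix + "*" for s in like)
    return exact_ok or like_ok


def requires_prefix(policy: dict, prefix: str) -> bool:
    """True if every statement that trusts the provider pins sub."""
    relevant = [s for s in as_list(policy["Statement"]) if trusts_provider(s)]
    return bool(relevant) and all(pins_subject(s, prefix) for s in relevant)


PREFIX = "wimse://identity.anthropic.com/org/org_01Hx7rQkPzT9sN3mVbJw2eYd/agent/"
# Assumption: a made-up statement, trimmed to the fields read above.
statement = {
    "Effect": "Allow",
    "Principal": {"Federated": f"arn:aws:iam::123456789012:oidc-provider/{PROVIDER}"},
    "Condition": {"StringLike": {SUB_KEY: PREFIX + "*"}},
}
print(requires_prefix({"Statement": [statement]}, PREFIX))                       # True
print(requires_prefix({"Statement": [{**statement, "Condition": {}}]}, PREFIX))  # False
```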

**5. Choose a bundle and connect**

Choose a bundle from the **Access bundle** list, or create one: click **New bundle** if the dialog shows it, enter a **Bundle name**, and click **Create bundle**. Then click **Connect role**. This creates a [connection](/docs/claude-tag/admins/add-connections) in that bundle, and the hosts you entered appear under its **Allowed hosts**. A role can be connected in one bundle only, and it applies wherever that bundle applies.

The **Cloud roles** table has **Role**, **Access bundle**, **Allowed hosts**, **Added**, and **Actions** columns. Each connection's name appears under **Role** with the role's ARN and an **AWS role** chip beneath it, and **Check trust policy** and **Remove** are under **Actions**.

## Let agents use the role

Claude uses the role in the channels where its bundle applies, within the [limits for channels with guests and Slack Connect channels](/docs/claude-tag/admins/federated-access/limits#channels-with-guests-and-slack-connect-channels). A bundle you created in the connect dialog applies nowhere until you choose places; see [Manage federated connections on the Connectors tab](/docs/claude-tag/admins/federated-access/overview#manage-federated-connections-on-the-connectors-tab).

Claude also needs to know what the role is for. Add a line like this to the scope's [custom instructions](/docs/claude-tag/admins/attach-to-scope#add-custom-instructions):

```text wrap theme={null}
Use the AWS CLI to read the S3 bucket example-reports in us-west-2. AWS access is already set up.
```

Claude calls AWS with `curl`, an AWS SDK, or the AWS CLI, as with an [AWS SigV4 credential](/docs/claude-tag/admins/connections/custom#aws-sigv4). [Agent Proxy](/docs/claude-tag/concepts/agent-identity#agent-proxy) signs each request at the network boundary with the role's temporary credentials, so the sandbox never holds them. Some tools, such as Docker with Amazon ECR, [don't work through the connection](/docs/claude-tag/admins/federated-access/limits#aws-requests-and-tools).

New threads pick up the connection on their own. In a thread already running, ask Claude to use AWS. If Claude still can't, send [`@Claude !restart`](/docs/claude-tag/users/commands#restart-a-stuck-or-wrong-context-session) in that thread. Claude then continues from a fresh session with your organization's current configuration.

## Verify the connection

[Federated connections](/docs/claude-tag/admins/federated-access/limits#where-federated-connections-work) work only in agent sessions, such as a Slack channel. A test from a personal session, such as a direct message with `@Claude`, won't work.

The connectivity check is Claude's own request to `sts.amazonaws.com`, so that host must be under the connection's **Allowed hosts** for this check, even though the sign-in itself needs no entry there. The call needs no permissions policy on the role. After the check passes, remove `sts.amazonaws.com` from the list. While it's listed, Claude can send any STS request signed with the role's credentials, and if the role is allowed to assume another role, the credentials AWS returns are readable in Claude's sandbox.

In a channel where the role's connection applies, start a new thread and send Claude this prompt:

```text wrap theme={null}
@Claude Connectivity check for this channel's AWS connection. Please run exactly:

curl -sS -o /tmp/resp.txt -w '%{http_code}' 'https://sts.amazonaws.com/?Action=GetCallerIdentity&Version=2011-06-15'

and tell me the HTTP status code it prints and, only if it is not 200, the first 200 characters of /tmp/resp.txt.
```

A status of 200 means the sign-in worked. Then check CloudTrail in the AWS account for an `AssumeRoleWithWebIdentity` event on your role whose identity provider names `identity.anthropic.com/agents`. Look in the US East (N. Virginia) region or in a multi-region trail, and allow a few minutes for the event to appear. Claude signs in at that region's STS endpoint, `sts.us-east-1.amazonaws.com`. If that endpoint refuses the sign-in or doesn't respond, Claude can try again at the global endpoint, `sts.amazonaws.com`, so one sign-in can appear as two events.
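
The sketch below picks those events out of the JSON from `aws cloudtrail lookup-events`. It assumes the records carry `userIdentity.identityProvider` and, on success, `responseElements.subjectFromWebIdentityToken`; check both against a real event. The `claude_sign_ins` helper is hypothetical, and the sample records are made up.

```python
import json

PROVIDER = "identity.anthropic.com/agents"

# Fetch real input with:
#   aws cloudtrail lookup-events --region us-east-1 \
#     --lookup-attributes AttributeKey=EventName,AttributeValue=AssumeRoleWithWebIdentity


def claude_sign_ins(lookup_output: str, role_arn: str) -> list:
    """Return (time, result, subject) for matching events (hypothetical helper)."""
    rows = []
    for item in json.loads(lookup_output)["Events"]:
        record = json.loads(item["CloudTrailEvent"])
        provider = record.get("userIdentity", {}).get("identityProvider", "")
        params = record.get("requestParameters") or {}
        if PROVIDER not in provider or params.get("roleArn") != role_arn:
            continue  # A different provider or a different role.
        response = record.get("responseElements") or {}
        rows.append((
            record["eventTime"],
            record.get("errorCode", "success"),
            response.get("subjectFromWebIdentityToken"),  # Assumed field name.
        ))
    return rows


ROLE = "arn:aws:iam::123456789012:role/ClaudeTag"
SUBJECT = "wimse://identity.anthropic.com/org/org_01Hx7rQkPzT9sN3mVbJw2eYd/agent/agent-a"
# Assumption: made-up records with a made-up agent ID and second provider.
records = [
    {"eventTime": "2025-01-15T12:00:00Z",
     "userIdentity": {"identityProvider": PROVIDER},
     "requestParameters": {"roleArn": ROLE},
     "responseElements": {"subjectFromWebIdentityToken": SUBJECT}},
    {"eventTime": "2025-01-15T12:01:00Z",
     "userIdentity": {"identityProvider": "idp.example.com"},
     "requestParameters": {"roleArn": ROLE}},
]
sample = json.dumps({"Events": [{"CloudTrailEvent": json.dumps(r)} for r in records]})
for row in claude_sign_ins(sample, ROLE):
    print(row)
```

The subject on a successful event is the value to use if you later pin the trust policy to that agent.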

The role session name is an opaque ID for the Claude session that signed in. Claude may reuse one sign-in's credentials for most of the hour across threads in the same channel, so not every request produces a sign-in event. If AWS keeps answering requests with 403, Claude signs in again within about five minutes.

If Claude reports that the request was refused, CloudTrail usually shows why.

* No sign-in event at all means Claude didn't sign in to AWS. Check that the host is in the connection's **Allowed hosts**, and that [no allowed domain takes priority](/docs/claude-tag/admins/federated-access/troubleshooting#requests-from-claude-arrive-with-no-token).
* An invalid-token or provider error on the sign-in usually means the identity provider's URL doesn't exactly match the issuer, `https://identity.anthropic.com/agents`.
* `AccessDenied` on the sign-in means the trust policy didn't accept the token. Check the `sub` condition and the condition-key prefix.
* A denied action after a successful sign-in means the trust policy accepted the token, but AWS refused that specific action. Check the role's permissions policy first, then any bucket policy, permissions boundary, or service control policy.
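
The cases above can be sketched as a small triage function over the sign-in records for the refused request. The `next_check` helper is hypothetical, and it matches invalid-token errors by the CloudTrail error `InvalidIdentityToken`.

```python
def next_check(sign_in_records: list) -> str:
    """Suggest where to look after a refused request (hypothetical helper)."""
    if not sign_in_records:
        return "Allowed hosts and allowed-domain priority"
    errors = [record.get("errorCode") for record in sign_in_records]
    if None in errors:
        # A record with no errorCode is treated as a successful sign-in.
        return "permissions policy, then other policies that limit the action"
    # InvalidIdentityToken points to the identity provider's settings.
    if any("InvalidIdentityToken" in e for e in errors):
        return "identity provider URL"
    if "AccessDenied" in errors:
        return "trust policy sub condition and condition-key prefix"
    return "troubleshooting page"


print(next_check([]))                               # Allowed hosts and allowed-domain priority
print(next_check([{"errorCode": "AccessDenied"}]))  # trust policy sub condition and condition-key prefix
```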

See [Troubleshoot federated agent access](/docs/claude-tag/admins/federated-access/troubleshooting) for the errors Claude shows.

## Disconnect a role

To disconnect a role, click **Remove** in the role's row of the **Cloud roles** table, then **Remove role** in the confirmation. Claude stops using the role within about a minute, in existing threads as well as new ones, and the connection is removed from its bundle. Credentials from an earlier sign-in stay valid in AWS until they expire, within 1 hour.

## Common errors

Two messages commonly appear while you connect a role:

* **"This role is already connected in the bundle"**: the role already has its one connection. Apply that bundle where you need the role instead; see [Manage federated connections on the Connectors tab](/docs/claude-tag/admins/federated-access/overview#manage-federated-connections-on-the-connectors-tab).
* **"Enter a role ARN like `arn:aws:iam::123456789012:role/ClaudeTag`"**: the **Role ARN** field rejected the value, most often because the ARN is in the AWS GovCloud (US) or AWS China partition, which can't be connected.

For other dialog messages, see [Troubleshoot federated agent access](/docs/claude-tag/admins/federated-access/troubleshooting).

If Claude reports HTTP 403 with a reason that starts with [`request blocked: federated connections work only in agent sessions`](/docs/claude-tag/admins/federated-access/troubleshooting#request-blocked-federated-connections-work-only-in-agent-sessions), the request came from a personal session, such as a direct message with `@Claude`. A personal session runs under a person's own account. [Federated connections](/docs/claude-tag/admins/federated-access/limits#where-federated-connections-work) work only in agent sessions, so test again from a new thread in a Slack channel where the connection [applies](/docs/claude-tag/admins/attach-to-scope#how-scopes-inherit).

## Related resources

* [Give Claude access](/docs/claude-tag/admins/add-connections): the bundle and connection model
* [Attach a bundle to a scope](/docs/claude-tag/admins/attach-to-scope): where a role connection applies
* [Identity token reference](/docs/claude-tag/admins/federated-access/token-reference): every claim in the token, lifetimes, and key rotation
* [Troubleshoot federated agent access](/docs/claude-tag/admins/federated-access/troubleshooting): console and runtime errors for every connection type
* [AWS SigV4 credential](/docs/claude-tag/admins/connections/custom#aws-sigv4): the stored-key alternative, and how Claude signs AWS requests