# Connect a gateway
Source: https://claude.com/docs/claude-tag/admins/federated-access/connect-a-gateway

Connect a gateway you run so Claude Tag can call your internal services with a short-lived identity token instead of a stored credential. This page covers what the gateway must check, how to register it in the console, and how to verify the connection.

> [!NOTE]
>
> Gateways are connected on the [**Federated agent access**](https://claude.ai/admin-settings/claude-tag/federated-cloud-access) page, under **Claude Tag** in the admin settings sidebar. Use its **Gateways** section. Connecting a gateway needs an organization Owner, or an admin with full Claude Tag management permission.

A gateway is a service you run between Claude and your internal systems. Every request Claude sends it carries a signed identity token naming your organization and the [agent](/docs/claude-tag/concepts/agent-identity) making the request (Claude's identity in one Slack channel). The gateway checks the token, decides what that agent may do, and forwards the request with your own credentials. No long-lived credential for your systems is stored in Claude.

Two terms recur on this page. The **subject check** is what your gateway does to every token, confirming it belongs to your organization. The **connection check** is what the console does once, when you connect the gateway, confirming that your gateway performs the subject check.

## Before you begin

* You're an organization Owner, or an admin with full Claude Tag management permission.
* The gateway has a public HTTPS address with a domain name, such as `https://gateway.example.com`, on the standard HTTPS port. The console rejects a path, port, trailing slash, IP address, private-network name, Anthropic-owned host, or cloud token-exchange host.
* The gateway can reach `https://identity.anthropic.com` to fetch Anthropic's signing keys.
* If you start from Anthropic's [sample gateway](https://github.com/anthropics/claude-tag-wif-gateway-sample) (Python, Apache 2.0), terminate TLS in front of it, because it listens on plain HTTP, and set its `audience` to the public address you register.
* An organization can register up to 5 addresses, counting gateways and authorization-server audience addresses together.
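
You can screen an address against the format rules above before you deploy. This is a minimal sketch, not the console's validator: `address_problems` is a hypothetical helper. It doesn't detect private-network names, and it doesn't know which hosts are Anthropic-owned or cloud token-exchange hosts.

```python
import ipaddress
from urllib.parse import urlsplit


def address_problems(address: str) -> list[str]:
    """Hypothetical helper: list the format rules an address breaks."""
    parts = urlsplit(address)
    host = parts.hostname or ""
    problems = []
    if parts.scheme != "https":
        problems.append("not https")
    if parts.path:  # A trailing slash parses as the path "/".
        problems.append("has a path or trailing slash")
    # Skip past IPv6 brackets so their colons aren't mistaken for a port.
    if ":" in parts.netloc.rpartition("]")[2]:
        problems.append("has a port")
    try:
        ipaddress.ip_address(host)
        problems.append("is an IP address")
    except ValueError:
        pass
    return problems


print(address_problems("https://gateway.example.com"))
# []
print(address_problems("https://gateway.example.com:8443/"))
# ['has a path or trailing slash', 'has a port']
```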

## Copy the values and deploy the gateway

In **Gateways**, click **Connect a gateway** and copy the **Issuer**, **JWKS URL**, **Subject prefix**, and **Control subject** rows from the **Set your gateway to accept these values** card, which appears as soon as the dialog opens and doesn't depend on the address. The card also has a **Tenant ID for tokens** row, your organization ID, which the token carries in its `tenant` claim. Then click **Cancel**; you register the gateway after deploying it.

Claude authenticates with a JSON Web Token (JWT) in the `Authorization: Bearer` header of every request. It reuses a token across a session's requests for about five minutes, or until your gateway answers one of them with 401, so don't treat a repeated `jti` as a replay. A busy session can use many tokens at the same time. Verify each token with a standard JWT or OpenID Connect (OIDC) library configured with these values.

| Value | What to configure |
| :- | :- |
| Issuer | `https://identity.anthropic.com/agents`, matched exactly. The OIDC discovery document is at `https://identity.anthropic.com/agents/.well-known/openid-configuration`. |
| Signing keys | The JSON Web Key Set (JWKS) named by `jwks_uri` in the discovery document, `https://identity.anthropic.com/agents/jwks.json`. Accept ES256 only. On an unknown key ID, refetch the key set before rejecting the token. |
| Audience | Your gateway address as the console stores it (the console converts the host to lowercase), for example `https://gateway.example.com`. The `aud` claim is a JSON array with one element, so use the library's audience option. |
| Subject prefix | `wimse://identity.anthropic.com/org/<your organization ID>/agent/`, copied from the dialog. Every token's `sub` claim names one agent in one organization. |
| Tenant | Your organization ID, the value between `/org/` and `/agent/` in the **Subject prefix**, carried in every token as the `tenant` claim. |
| Control subject | A reserved test identity in your organization, copied from the dialog. Anthropic uses it only for the connection check. |
| Expiry | Tokens expire 10 minutes after they're issued. Check `exp`, allowing up to 60 seconds of clock skew. |
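
The issuer, key, audience, and expiry rows map onto library options roughly as follows. This is a minimal sketch that assumes a recent PyJWT release with its `crypto` extra; any standard JWT library works. `verify_token` is a hypothetical name, and the audience is the example address.

```python
import jwt  # Assumption: PyJWT, installed with the "crypto" extra for ES256.

ISSUER = "https://identity.anthropic.com/agents"
JWKS_URL = "https://identity.anthropic.com/agents/jwks.json"
AUDIENCE = "https://gateway.example.com"  # Replace with your registered address.

# Recent PyJWT releases cache the key set and refetch it on an unknown key ID.
jwks_client = jwt.PyJWKClient(JWKS_URL)


def verify_token(authorization: str, keys=jwks_client) -> dict:
    """Hypothetical helper: return verified claims or raise jwt.PyJWTError."""
    scheme, _, token = authorization.partition(" ")
    if scheme.lower() != "bearer" or not token:
        raise jwt.InvalidTokenError("missing bearer token")
    signing_key = keys.get_signing_key_from_jwt(token)
    return jwt.decode(
        token,
        signing_key.key,
        algorithms=["ES256"],  # Never take the algorithm from the token.
        audience=AUDIENCE,     # Matches against the one-element aud array.
        issuer=ISSUER,
        leeway=60,             # Seconds of allowed clock skew.
        options={"require": ["exp", "iss", "aud", "sub"]},
    )
```

A token that passes here is authentic, but it could still come from any organization, so this function isn't sufficient on its own.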

The subject check is yours to implement, and it's required, because every organization's tokens come from the same issuer; see [Authorize on the subject](/docs/claude-tag/admins/federated-access/token-reference#authorize-on-the-subject). Implement the check in one of two forms, strongest first:

* Accept only an explicit list of your own agents' full subjects, when your use case allows it. The sample gateway does this by default and offers the prefix form below as an opt-in setting. You can [copy a channel's subject from its **Advanced** tab](/docs/claude-tag/admins/federated-access/token-reference#find-the-subject-for-a-channel). A channel's agent ID changes when the Slack channel is deleted and recreated, and it can also change when the channel is [shared with another workspace in your Enterprise Grid](/docs/claude-tag/admins/federated-access/token-reference#subject) or stops being shared. Update the list whenever an ID changes.
* Otherwise, reject every token whose `sub` doesn't start with your **Subject prefix**, or pin `iss` and `tenant` together. The `tenant` claim is your organization ID, the same value the subject carries between `/org/` and `/agent/`, so checking it is the subject check in claim form. This is the minimum.
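
Both forms, including the `tenant` variant, can be sketched as predicates over claims whose signature, audience, and expiry are already verified. The organization ID, agent IDs, and function names are hypothetical placeholders; copy the real organization ID and **Control subject** from the dialog, and a channel's subject from its **Advanced** tab.

```python
ISSUER = "https://identity.anthropic.com/agents"
ORG_ID = "example-org"  # Hypothetical placeholder for your organization ID.
SUBJECT_PREFIX = f"wimse://identity.anthropic.com/org/{ORG_ID}/agent/"

# Hypothetical full subjects: one channel's agent and the Control subject.
ALLOWED_SUBJECTS = {
    SUBJECT_PREFIX + "example-channel-agent",
    SUBJECT_PREFIX + "example-control-subject",
}


def accepted_by_list(claims: dict) -> bool:
    """Strongest form: only subjects you listed explicitly."""
    return claims.get("sub") in ALLOWED_SUBJECTS


def accepted_by_prefix(claims: dict) -> bool:
    """Minimum form: any agent in your organization."""
    sub = claims.get("sub")
    return isinstance(sub, str) and sub.startswith(SUBJECT_PREFIX)


def accepted_by_tenant(claims: dict) -> bool:
    """The minimum form expressed as claims: iss and tenant pinned together."""
    return claims.get("iss") == ISSUER and claims.get("tenant") == ORG_ID
```

Keep the trailing `/agent/` in the prefix. Without it, an organization whose ID merely begins with yours would also match.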

For the connection check, the gateway also needs a route at the address itself, with no path. The route answers an empty `POST` by verifying the token and reporting whether the subject is accepted (2xx if it is, 401 or 403 if not), and does nothing else. Agents normally call a path; the root route exists for the connection check, and an agent that calls it gets the same accept-or-reject answer. The sample gateway calls this its readiness route. The check sends the route two requests, and any status other than the expected one fails the check:

* A token valid in every other way (your audience, Anthropic's issuer and signature, unexpired) whose subject isn't your organization. The gateway must answer 401 or 403. Only the `tenant` or subject check can reject it.
* A token for the **Control subject**. The gateway must answer 2xx. A gateway that lists exact subjects must include the control subject in its list, and a prefix or `tenant` check accepts it on its own, because it belongs to your organization. Either way, map it to no service.
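
A root route that satisfies both requests could look like this minimal sketch, which uses Python's standard `http.server` rather than the sample gateway's code. `TokenError`, `verify`, and `is_accepted` are hypothetical stand-ins for your token verification and subject check, and splitting 401 from 403 this way is one reasonable choice.

```python
from collections.abc import Callable
from http.server import BaseHTTPRequestHandler


class TokenError(Exception):
    """Hypothetical error raised when signature or claim verification fails."""


def root_status(
    authorization: str,
    verify: Callable[[str], dict],
    is_accepted: Callable[[dict], bool],
) -> int:
    """Decide the status for an empty POST to the root route."""
    try:
        claims = verify(authorization)
    except TokenError:
        return 401  # Missing, expired, or badly signed token.
    # An authentic token from another organization gets 403 here;
    # the Control subject gets 200.
    return 200 if is_accepted(claims) else 403


def make_handler(verify, is_accepted):
    """Build a handler whose root route reports a decision and calls no service."""

    class Handler(BaseHTTPRequestHandler):
        def do_POST(self):
            if self.path == "/":
                header = self.headers.get("Authorization", "")
                status = root_status(header, verify, is_accepted)
            else:
                status = 404  # Service routes are omitted from this sketch.
            self.send_response(status)
            self.send_header("Content-Length", "0")
            self.end_headers()

    return Handler
```

Like the sample gateway, this handler speaks plain HTTP, so it needs TLS terminated in front of it.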

With the sample gateway, set `audience` in `config.yaml` to your registered address and add a `principals` entry for the **Control subject** with `allowed_services: []` (the example config has a placeholder organization ID).

By default the sample accepts only the subjects listed under `principals`; an agent that isn't listed gets 403, and the sample logs its full subject. Before you add a logged subject to `principals`, check that it starts with your **Subject prefix**. Don't add a subject that fails this check, and remove any listed subject that fails it. To accept every agent in your organization instead, add an `organization_principals` entry keyed by your **Subject prefix**. The control subject still needs its exact `principals` entry either way.
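
This review can be scripted. The sketch below assumes you've already extracted the logged subjects and the subjects listed under `principals` into two sets; `review_subjects` and the IDs are hypothetical.

```python
def review_subjects(
    logged: set[str], listed: set[str], prefix: str
) -> tuple[set[str], set[str]]:
    """Hypothetical helper: return (candidates to add, entries to remove)."""
    # Logged subjects in your organization that aren't listed yet.
    candidates = {sub for sub in logged if sub.startswith(prefix)} - listed
    # Listed subjects outside your organization.
    to_remove = {sub for sub in listed if not sub.startswith(prefix)}
    return candidates, to_remove


base = "wimse://identity.anthropic.com/org/"
prefix = base + "example-org/agent/"  # Hypothetical Subject prefix.
candidates, to_remove = review_subjects(
    logged={prefix + "new-agent", base + "other-org/agent/probe"},
    listed={prefix + "known-agent", base + "other-org/agent/stale"},
    prefix=prefix,
)
```

Passing the prefix check makes a subject eligible, not approved. You still decide which services each candidate may use.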

Never forward the Claude Tag token downstream; replace the `Authorization` header with your own credential. Treat the request's path as untrusted. Add your credential only after checking two things: that the exact address you're about to call still points at your own service, and that the service will interpret that address as a route the agent may use.
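
One conservative way to do this is to allow only plain path segments, so that `..`, `//`, `@`, and percent-encoded characters never reach the service. This is a minimal sketch: the upstream address, forwarded headers, and function name are hypothetical, the bearer scheme for your credential is an assumption, and query strings are left out.

```python
import re
from urllib.parse import urlsplit

UPSTREAM = "https://tickets.internal.example.com"  # Hypothetical service.
PLAIN_PATH = re.compile(r"(/[A-Za-z0-9_-]+)+")
FORWARDED_HEADERS = {"accept", "content-type"}  # Assumption: extend as needed.


def build_upstream_request(
    path: str, headers: dict, allowed_routes: set[str], credential: str
) -> tuple[str, dict]:
    """Hypothetical helper: return (url, headers) or raise PermissionError."""
    if not PLAIN_PATH.fullmatch(path):
        raise PermissionError("path contains unsupported characters")
    # Match whole segments so "/tickets" doesn't also allow "/tickets-admin".
    if not any(path == r or path.startswith(r + "/") for r in allowed_routes):
        raise PermissionError("route not allowed for this agent")

    url = UPSTREAM + path
    target, expected = urlsplit(url), urlsplit(UPSTREAM)
    if (target.scheme, target.netloc) != (expected.scheme, expected.netloc):
        raise PermissionError("final address left the upstream service")

    # The allowlist drops the incoming Authorization header and its token.
    outgoing = {k: v for k, v in headers.items() if k.lower() in FORWARDED_HEADERS}
    outgoing["Authorization"] = f"Bearer {credential}"  # Assumed scheme.
    return url, outgoing
```

When you send the request, turn off automatic redirects in your HTTP client, because a redirect leads to an address you haven't checked.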

## Register the gateway in the console

**1. Open the Connect a gateway dialog**

In **Gateways**, click **Connect a gateway**.

**2. Enter the gateway address**

In the **Gateway address** field, enter `https://` followed by the host only, in lowercase, for example `https://gateway.example.com`. This address is the token's audience.

**3. Confirm the subject check**

Select the **This gateway checks that each token's subject belongs to your organization** checkbox. The **Run check and connect** button stays disabled until you do. Select it only if the gateway rejects every subject outside your organization, by explicit list, by prefix, or by the `tenant` claim.

**4. Run the connection check**

Leave the **Run the check** option selected and click **Run check and connect**. The check can take up to a minute. If it fails, nothing is registered; see [Common errors](#common-errors).

If the gateway can't be reached from the internet yet, select the **Skip the check** option, enter a **Reason for skipping**, and click **Connect without the check**. The reason is shown in the **Gateways** table, under the **Skipped** result's **Details**.

Entering an address that is already registered runs the check again (unless you skip it) without changing the stored result, then moves to the bundle step.

**5. Add the gateway to a bundle**

Choose a bundle from the **Access bundle** list, or create one: click **New bundle** if the dialog shows it, enter a **Bundle name**, and click **Create bundle**. Then click **Add to bundle**. This creates a connection in that bundle, with the gateway's host as its allowed website. A gateway can be in more than one bundle, and it applies wherever those bundles apply. The **Access bundle** list offers only the bundles the gateway isn't in yet. Click **Not now** to finish without a bundle.

The **Gateways** table lists each gateway with its **Access bundles**, its **Connection check** result (**Passed**, or **Skipped** with the reason you gave under **Details**), when it was added, and the **Add to bundle** and **Remove** actions. For a gateway that is already in a bundle, the add action reads **Add to another bundle**.

To add an already registered gateway to a bundle, click the add action in its row, which opens the dialog at the bundle step. Entering the address again in **Connect a gateway** also reaches the bundle step, but unless you skip the check, it runs again first, and that run counts toward the check limit.

## Let agents reach the gateway

Claude uses the gateway in the channels where its bundle applies, within the [limits for channels with guests and Slack Connect channels](/docs/claude-tag/admins/federated-access/limits#channels-with-guests-and-slack-connect-channels). A bundle you created in the connect dialog applies nowhere until you choose places; see [Manage federated connections on the Connectors tab](/docs/claude-tag/admins/federated-access/overview#manage-federated-connections-on-the-connectors-tab).

Claude also needs to know the gateway exists. Add a line like this to the scope's [custom instructions](/docs/claude-tag/admins/attach-to-scope#add-custom-instructions):

```text
Internal APIs are behind https://gateway.example.com. Call GET /list-services there to see what is available.
```

The sample gateway serves `GET /list-services` for this; an OpenAPI document named in the instructions works as well.
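
If you build your own discovery route, one option is to list only what the calling agent may use. This is a minimal sketch; the response shape, service names, and `list_services` function are hypothetical and don't describe the sample gateway's output.

```python
import json

# Hypothetical catalog of services behind the gateway.
CATALOG = {
    "tickets": "GET /tickets/<id> returns one support ticket.",
    "deploys": "GET /deploys returns recent deployments.",
}


def list_services(subject: str, allowed_services: dict[str, list[str]]) -> str:
    """Hypothetical helper: JSON body for a subject that passed verification."""
    names = allowed_services.get(subject, [])  # Unmapped subjects see nothing.
    services = [
        {"name": name, "description": CATALOG[name]}
        for name in names
        if name in CATALOG
    ]
    return json.dumps({"services": services})
```

A subject mapped to no service, such as the **Control subject**, gets an empty list.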

New threads pick up the connection on their own. In a thread already running, ask Claude to use the gateway and include its address. If Claude still can't see the gateway, send [`@Claude !restart`](/docs/claude-tag/users/commands#restart-a-stuck-or-wrong-context-session) in that thread. Claude then continues from a fresh session with your organization's current configuration.

## Verify the connection

[Federated connections](/docs/claude-tag/admins/federated-access/limits#where-federated-connections-work) work only in agent sessions, such as a Slack channel. A test from a personal session, such as a direct message with `@Claude`, won't work.

In a channel where the gateway's connection applies, start a new thread and ask Claude to make a small read through the gateway:

```text
@Claude call GET /list-services on https://gateway.example.com and tell me what it returns.
```

If your gateway logs subjects and decisions, confirm the request arrived with a token that passed every check and a subject starting with your **Subject prefix**. [Agent Proxy](/docs/claude-tag/concepts/agent-identity#agent-proxy) attaches the token at the network boundary, outside the sandbox.
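
A decision log that supports this confirmation needs only a few verified claims, not the token itself, which stays usable until it expires. This is a minimal sketch; the field names and the `decision_record` function are hypothetical.

```python
import json
import logging

logger = logging.getLogger("gateway.decisions")  # Hypothetical logger name.


def decision_record(claims: dict, path: str, status: int, prefix: str) -> str:
    """Hypothetical helper: log and return one JSON line per decision."""
    subject = claims.get("sub", "")
    line = json.dumps({
        "sub": subject,
        "jti": claims.get("jti"),  # Repeats across requests are expected.
        "in_organization": subject.startswith(prefix),
        "path": path,
        "status": status,
    })
    logger.info(line)
    return line
```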

To disconnect a gateway, click **Remove** in the gateway's row of the **Gateways** table and confirm with **Remove gateway**. Claude stops using the gateway at once. A token issued before the removal stays valid until it expires, within 10 minutes.

## Common errors

While connecting, you may see **"The check didn't pass"**. It means the gateway isn't reachable from the internet over HTTPS, its root route doesn't answer an empty `POST` directly, or the subject check is missing or rejects the **Control subject**. See [The check didn't pass](/docs/claude-tag/admins/federated-access/troubleshooting#the-check-didn%E2%80%99t-pass).
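
You can probe the first two causes yourself from a machine outside your network. This minimal sketch sends an empty `POST` with no token and doesn't follow redirects. `probe_root` and `interpret` are hypothetical names, and expecting 401 or 403 for a request with no token is an assumption about how your gateway behaves.

```python
import http.client
from urllib.parse import urlsplit


def probe_root(address: str) -> int:
    """Hypothetical helper: status of an empty, tokenless POST to the root."""
    # http.client verifies the TLS certificate and never follows redirects.
    conn = http.client.HTTPSConnection(urlsplit(address).netloc, timeout=10)
    try:
        conn.request("POST", "/", body=b"")
        return conn.getresponse().status
    finally:
        conn.close()


def interpret(status: int) -> str:
    """Hypothetical helper: what the status suggests about the root route."""
    if status in (401, 403):  # Assumption: a missing token is rejected this way.
        return "reachable and rejecting requests without a token"
    if 300 <= status < 400:
        return "redirecting instead of answering directly"
    if 200 <= status < 300:
        return "accepting requests without a token"
    return "not handling POST at the root as expected"
```

Run `interpret(probe_root("https://gateway.example.com"))` with your own address. A connection or certificate error points to the reachability cause. The probe can't exercise the subject check, because that needs a token signed by Anthropic.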

A bundle-step note that the gateway is already in a bundle isn't an error; the **Access bundle** list then offers the bundles it isn't in yet. To use the gateway in more channels without adding it to another bundle, apply a bundle it's in wherever you need the gateway; see [Manage federated connections on the Connectors tab](/docs/claude-tag/admins/federated-access/overview#manage-federated-connections-on-the-connectors-tab).

For other dialog messages, see [Troubleshoot federated agent access](/docs/claude-tag/admins/federated-access/troubleshooting).

If Claude reports HTTP 403 with a reason that starts with [`request blocked: federated connections work only in agent sessions`](/docs/claude-tag/admins/federated-access/troubleshooting#request-blocked-federated-connections-work-only-in-agent-sessions), the request came from a personal session, such as a direct message with `@Claude`. A personal session runs under a person's own account. [Federated connections](/docs/claude-tag/admins/federated-access/limits#where-federated-connections-work) work only in agent sessions, so test again from a new thread in a Slack channel where the connection [applies](/docs/claude-tag/admins/attach-to-scope#how-scopes-inherit).

## Related resources

* [Give Claude access](/docs/claude-tag/admins/add-connections): the bundle and connection model
* [Attach a bundle to a scope](/docs/claude-tag/admins/attach-to-scope): where a gateway connection applies
* [Identity token reference](/docs/claude-tag/admins/federated-access/token-reference): every claim in the token, lifetimes, and key rotation
* [Troubleshoot federated agent access](/docs/claude-tag/admins/federated-access/troubleshooting): console and runtime errors for every connection type
* [Sample gateway](https://github.com/anthropics/claude-tag-wif-gateway-sample): a reference gateway with offline tests