# Connect a Google Cloud identity
Source: https://claude.com/docs/claude-tag/admins/federated-access/gcp

Let Claude call Google Cloud through workload identity federation with a short-lived identity token instead of a service account key. Covers the pool, provider, and IAM grants to create, with or without a service account, and how to connect the identity in the console.

> [!NOTE]
>
> Google Cloud identities are connected on the [**Federated agent access**](https://claude.ai/admin-settings/claude-tag/federated-cloud-access) page, under **Claude Tag** in the admin settings sidebar. Use its **Cloud roles** section. Connecting an identity needs an organization Owner, or an admin with full Claude Tag management permission.

With a Google Cloud identity connection, Claude exchanges a short-lived identity token at a workload identity pool you create and calls Google Cloud APIs with the result. No service account key is stored in Claude. The token names your organization and the [agent](/docs/claude-tag/concepts/agent-identity) making the request (Claude's identity in one Slack channel), and your pool's attribute condition decides which tokens to accept. If someone else manages your Google Cloud project, give them the values from Claude's admin settings and the settings below; the console steps need an organization Owner or a [Claude Tag admin](/docs/claude-tag/admins/restrict-access#delegate-claude-tag-administration).

Before you start, decide whether Claude acts as the federated identity itself, with roles granted to it directly, or as a service account you create. Both forms are covered below.

## Before you begin

* You're an organization Owner, or an admin with full Claude Tag management permission.
* You can create a workload identity pool and provider in a Google Cloud project (any project; it doesn't have to own the resources) and grant IAM roles on the resources Claude will use. Use a workload identity pool; workforce identity pools aren't supported.
* If an organization policy restricts which issuers your workload identity pools may trust, allow `https://identity.anthropic.com/agents` first.
* You know which Google API hosts Claude will call, for example `storage.googleapis.com`.

## Copy the values from the console

In **Cloud roles**, click **Connect a Google Cloud identity** and copy the **Issuer** and **Subject prefix** rows from the **Set the workload identity provider to accept these values** card (the **JWKS URL** row isn't needed, because Google reads the keys from the issuer). The card also has a **Tenant ID for tokens** row with your organization ID, and an **Attribute condition** row holding the prefix form of the condition in [Create the pool and provider in Google Cloud](#create-the-pool-and-provider-in-google-cloud). Then click **Cancel**; you connect the identity after setting up Google Cloud.

| Value | What it is |
| :- | :- |
| Issuer | `https://identity.anthropic.com/agents`. The issuer URL of the provider you create in the pool. |
| Subject prefix | `wimse://identity.anthropic.com/org/<your organization ID>/agent/`. Every token's subject starts with this prefix and ends with one agent's ID. The organization ID between `/org/` and `/agent/` is also the value of the token's `tenant` claim. |
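
If you script the Google Cloud setup, you can read both IDs out of these values instead of retyping them. This is a minimal sketch. It assumes that an organization ID contains no `/`. The IDs `org-1234` and `agent-a` and the helper names are hypothetical.

```python
import re

# Hypothetical value: copy the real one from the Subject prefix row.
SUBJECT_PREFIX = "wimse://identity.anthropic.com/org/org-1234/agent/"

# Assumption: the organization ID contains no "/".
PREFIX_PATTERN = re.compile(r"wimse://identity\.anthropic\.com/org/([^/]+)/agent/")


def org_id(prefix: str) -> str:
    """Return the ID between /org/ and /agent/, which is also the tenant claim."""
    match = PREFIX_PATTERN.fullmatch(prefix)
    if match is None:
        raise ValueError(f"not a subject prefix: {prefix}")
    return match.group(1)


def agent_id(subject: str, prefix: str) -> str:
    """Return the part of a full subject that follows the prefix."""
    if not subject.startswith(prefix) or subject == prefix:
        raise ValueError(f"not an agent subject under {prefix}: {subject}")
    return subject[len(prefix):]


print(org_id(SUBJECT_PREFIX))  # org-1234
print(agent_id(SUBJECT_PREFIX + "agent-a", SUBJECT_PREFIX))  # agent-a
```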

## Create the pool and provider in Google Cloud

Create a workload identity pool and an OpenID Connect (OIDC) provider in it with these settings. Replace `<your organization ID>` with the ID from your **Subject prefix**.

| Setting | Value |
| :- | :- |
| Issuer URL | `https://identity.anthropic.com/agents` |
| Allowed audiences | Leave at Google's default, the provider's own resource name, which Google accepts with or without a leading `https:`. Claude sends the name exactly as you enter it in Claude's admin settings, so if you pin allowed audiences instead, pin that same spelling. |
| Attribute mapping | `google.subject` = `assertion.sub`. You can also map `attribute.org` = `assertion.tenant`, which lets you grant roles to all of your organization's agents as one principal set in [Grant access](#grant-access). |
| Attribute condition | `assertion.sub == "<full subject>"` for one agent. To allow several agents, write one comparison per agent and join them with the logical OR operator of the Common Expression Language (CEL). To admit every agent in your organization instead, use `assertion.sub.startsWith("wimse://identity.anthropic.com/org/<your organization ID>/agent/")`. |
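
One way to apply these settings is with the gcloud CLI. This sketch prints the two commands instead of running them, so you can review them first. It assumes the prefix form of the condition, a project `my-project`, a pool `claude`, and a provider `agents`. The organization ID `org-1234` is hypothetical.

```python
import shlex

# Example values: replace them with your own. ORG_ID is hypothetical.
PROJECT_ID = "my-project"
POOL_ID = "claude"
PROVIDER_ID = "agents"
ORG_ID = "org-1234"

ISSUER = "https://identity.anthropic.com/agents"
PREFIX = f"wimse://identity.anthropic.com/org/{ORG_ID}/agent/"

# Prefix form: admits every agent in the organization.
condition = f'assertion.sub.startsWith("{PREFIX}")'

create_pool = [
    "gcloud", "iam", "workload-identity-pools", "create", POOL_ID,
    f"--project={PROJECT_ID}",
    "--location=global",
]

# No --allowed-audiences flag, so Google's default audience applies.
create_provider = [
    "gcloud", "iam", "workload-identity-pools", "providers", "create-oidc", PROVIDER_ID,
    f"--project={PROJECT_ID}",
    "--location=global",
    f"--workload-identity-pool={POOL_ID}",
    f"--issuer-uri={ISSUER}",
    "--attribute-mapping=google.subject=assertion.sub,attribute.org=assertion.tenant",
    f"--attribute-condition={condition}",
]

# shlex.join quotes each argument, so the CEL double quotes survive the shell.
for command in (create_pool, create_provider):
    print(shlex.join(command))
```

Setting the condition in the command that creates the provider means the provider never exists without one.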

Google doesn't require an attribute condition, and nothing checks it for you. Without one, agents of every other Claude Tag organization can authenticate to your pool, because every organization's tokens come from the same issuer; see [Authorize on the subject](/docs/claude-tag/admins/federated-access/token-reference#authorize-on-the-subject). The condition on `assertion.sub` is the subject check every connection type needs. The exact form accepts only the agents you list, and the prefix form accepts every agent in your organization, because every subject carries your organization ID between `/org/` and `/agent/`.

Listing exact subjects is the strongest form. The prefix form is the minimum, and it admits every agent in your organization to the pool. With the prefix form, you can still limit access by granting IAM roles only to individual agents' `principal://` members, as shown under [Grant access](#grant-access).

To get a subject, [copy it from the channel's **Advanced** tab](/docs/claude-tag/admins/federated-access/token-reference#find-the-subject-for-a-channel) in Claude's admin settings. If the tab doesn't show one, find it in Cloud Audit Logs after a first exchange.

When a Slack channel is deleted and recreated, the new channel's agent has a new ID. A channel's agent ID can also change when the channel is [shared with another workspace in your Enterprise Grid](/docs/claude-tag/admins/federated-access/token-reference#subject) or stops being shared. In either case, update the condition, the grants, and the [VPC Service Controls rules](#allow-the-connection-through-a-vpc-service-controls-perimeter) that name the agent. Before you add a subject to any of them, check that it starts with your **Subject prefix**.
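
As a sketch of that upkeep, the script here checks each subject against the prefix, joins the comparisons with CEL's `||` operator, and prints a gcloud command that updates the provider's condition. The IDs `org-1234`, `agent-a`, and `agent-b` and the helper `exact_condition` are hypothetical, and it assumes a pool `claude` and a provider `agents` in `my-project`.

```python
import shlex

# Hypothetical IDs: use your own prefix and the subjects you copied.
PREFIX = "wimse://identity.anthropic.com/org/org-1234/agent/"
SUBJECTS = [PREFIX + "agent-a", PREFIX + "agent-b"]


def exact_condition(subjects: list[str], prefix: str) -> str:
    """Build a CEL condition that accepts only the listed subjects."""
    if not subjects:
        raise ValueError("list at least one subject")
    for subject in subjects:
        # Refuse a subject from another organization, or the bare prefix.
        if not subject.startswith(prefix) or subject == prefix:
            raise ValueError(f"not an agent subject under {prefix}: {subject}")
    return " || ".join(f'assertion.sub == "{subject}"' for subject in subjects)


update_provider = [
    "gcloud", "iam", "workload-identity-pools", "providers", "update-oidc", "agents",
    "--project=my-project",
    "--location=global",
    "--workload-identity-pool=claude",
    f"--attribute-condition={exact_condition(SUBJECTS, PREFIX)}",
]
print(shlex.join(update_provider))
```

The update sets the whole condition, so list every agent that should keep access, not only the new one.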

A condition that lists exact subjects [refuses each new agent](/docs/claude-tag/admins/federated-access/troubleshooting#a-connection-works-in-one-channel-but-not-in-a-new-one) until you add its subject. If your [IAM grants](#grant-access) or [VPC Service Controls rules](#allow-the-connection-through-a-vpc-service-controls-perimeter) name individual agents, add the new agent to those too, whichever form the condition uses. A new channel gets its own agent, except in cases such as a public channel shared across workspaces in your Enterprise Grid. Each group DM also gets its own agent, and so does each [direct message from a member without a Claude account](/docs/claude-tag/admins/restrict-access#direct-messages-from-members-without-a-claude-account).

After a public channel is shared inside your Enterprise Grid, [other sessions can use its agent ID](/docs/claude-tag/admins/federated-access/token-reference#subject), such as sessions in other public channels shared the same way. A rule pinned to that agent's subject accepts tokens from all of them.

Mapping `attribute.org` from `assertion.tenant` is optional and uses standard Google attribute mapping. The `tenant` claim carries the same organization ID as the subject, so the condition `attribute.org == "<your organization ID>"` admits the same agents as the prefix check.
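
To compare the forms side by side, this sketch models each condition as a Python function and applies it to three sample tokens. It's a model of the logic, not a CEL evaluator, and every ID in it is hypothetical.

```python
# Hypothetical IDs throughout.
ORG_ID = "org-1234"
PREFIX = f"wimse://identity.anthropic.com/org/{ORG_ID}/agent/"
LISTED = {PREFIX + "agent-a"}

# The sub and tenant claims of three tokens from the same issuer.
tokens = {
    "listed agent": {"sub": PREFIX + "agent-a", "tenant": ORG_ID},
    "new agent": {"sub": PREFIX + "agent-new", "tenant": ORG_ID},
    "other organization": {
        "sub": "wimse://identity.anthropic.com/org/org-9999/agent/agent-z",
        "tenant": "org-9999",
    },
}

# Python stand-ins for the CEL conditions.
conditions = {
    "none": lambda claims: True,
    "exact": lambda claims: claims["sub"] in LISTED,
    "prefix": lambda claims: claims["sub"].startswith(PREFIX),
    "attribute.org": lambda claims: claims["tenant"] == ORG_ID,
}

accepted = {
    name: [label for label, claims in tokens.items() if accepts(claims)]
    for name, accepts in conditions.items()
}

for name, labels in accepted.items():
    print(f"{name}: {', '.join(labels)}")
# none: listed agent, new agent, other organization
# exact: listed agent
# prefix: listed agent, new agent
# attribute.org: listed agent, new agent
```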

## Grant access

Choose one of the two forms. The console step "Name the service account, or leave the field empty" depends on your choice.

> [!WARNING]
>
> In either form, don't grant the federated identity or the service account any permission that lets Claude run its own code as a service account, for example on a virtual machine. That code could obtain a Google credential that works outside Claude. Check the roles you grant for permissions such as these:
>
> * **`iam.serviceAccounts.actAs`**: lets Claude attach a service account to a workload it can create. The **Service Account User** role (`roles/iam.serviceAccountUser`) includes this permission. The [form with a service account](#with-a-service-account) works without it.
> * **`aiplatform.customJobs.create`**: lets Claude run a custom training job, even without `iam.serviceAccounts.actAs`. The **Agent Platform User** role (`roles/aiplatform.user`) includes this permission and others that run code. To let Claude call models, grant a custom role with `aiplatform.endpoints.predict` instead.
>
> Google Cloud's basic roles **Owner**, **Editor**, **Admin**, and **Writer** include both permissions.

### Without a service account

Grant IAM roles on each resource directly to the federated identity. To grant a role to one agent, use the agent's full subject, unescaped, for example `principal://iam.googleapis.com/projects/123456789/locations/global/workloadIdentityPools/claude/subject/wimse://identity.anthropic.com/org/<your organization ID>/agent/<agent ID>`.

To grant a role to all of your organization's agents at once, map `attribute.org` from `assertion.tenant` as described under [Create the pool and provider in Google Cloud](#create-the-pool-and-provider-in-google-cloud). Then use this principal set, with your own project number, pool ID, and organization ID:

```text wrap theme={null}
principalSet://iam.googleapis.com/projects/123456789/locations/global/workloadIdentityPools/claude/attribute.org/<your organization ID>
```
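
This sketch builds both kinds of member and prints a gcloud command that grants a role on one bucket. The organization and agent IDs and the helper names are hypothetical, and `roles/storage.objectViewer` on `example-reports` is only an example grant.

```python
import shlex

# Example values: replace them with your own. ORG_ID is hypothetical.
PROJECT_NUMBER = "123456789"
POOL_ID = "claude"
ORG_ID = "org-1234"

POOL = (
    f"iam.googleapis.com/projects/{PROJECT_NUMBER}"
    f"/locations/global/workloadIdentityPools/{POOL_ID}"
)


def agent_member(agent_id: str) -> str:
    """Member for one agent. The subject goes in unescaped."""
    subject = f"wimse://identity.anthropic.com/org/{ORG_ID}/agent/{agent_id}"
    return f"principal://{POOL}/subject/{subject}"


def org_member() -> str:
    """Member for all of the organization's agents. Needs the attribute.org mapping."""
    return f"principalSet://{POOL}/attribute.org/{ORG_ID}"


def grant_on_bucket(bucket: str, member: str, role: str) -> str:
    """Return a command that binds the role on the bucket, not on the project."""
    return shlex.join([
        "gcloud", "storage", "buckets", "add-iam-policy-binding", f"gs://{bucket}",
        f"--member={member}",
        f"--role={role}",
    ])


# Example grant to one hypothetical agent.
print(grant_on_bucket("example-reports", agent_member("agent-a"), "roles/storage.objectViewer"))
```

`roles/storage.objectViewer` doesn't include `storage.buckets.get`, which the check under [Verify the connection](#verify-the-connection) needs.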

Grant only what Claude needs, and grant nothing to the pool-wide principal set (`principalSet://…/workloadIdentityPools/claude/*`). In this form, don't grant the federated identity any permission that mints credentials, such as `iam.serviceAccounts.getAccessToken`, `iam.serviceAccounts.signJwt`, or service account key creation, because Claude could then obtain a Google credential that works outside Claude. (The form with a service account grants one such permission on purpose, on one service account.)
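
To check a role before you grant it, you can compare its permissions with the ones this page warns about. This sketch assumes the JSON that `gcloud iam roles describe --format=json` prints, which lists permissions under `includedPermissions`. The two sample roles are hypothetical, and the set of flagged permissions isn't exhaustive.

```python
import json

# Permissions this page warns about. Not exhaustive: others also run code or mint credentials.
FLAGGED = {
    "iam.serviceAccounts.actAs",
    "aiplatform.customJobs.create",
    "iam.serviceAccounts.getAccessToken",
    "iam.serviceAccounts.signJwt",
    "iam.serviceAccountKeys.create",
}


def flagged_permissions(role_json: str) -> list[str]:
    """Return the flagged permissions that a role definition includes."""
    role = json.loads(role_json)
    return sorted(FLAGGED & set(role.get("includedPermissions", [])))


# Hypothetical role definitions standing in for gcloud output.
narrow = json.dumps({"includedPermissions": ["aiplatform.endpoints.predict"]})
broad = json.dumps({
    "includedPermissions": ["aiplatform.endpoints.predict", "aiplatform.customJobs.create"],
})

print(flagged_permissions(narrow))  # []
print(flagged_permissions(broad))  # ['aiplatform.customJobs.create']
```

An empty result only means that none of the listed permissions appear, so still read the role's full permission list.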

### With a service account

Create a dedicated service account in any project and grant it the roles Claude needs. The console accepts only addresses of the form `<name>@<project>.iam.gserviceaccount.com`, so the default Compute Engine and App Engine service accounts can't be used. Enable the IAM Service Account Credentials API in the service account's project. Then grant the **Workload Identity User** role (`roles/iam.workloadIdentityUser`) to the same `principalSet://` or `principal://` member as in [Without a service account](#without-a-service-account), on the service account's own IAM policy rather than on the project. Don't grant the service account any permission to mint further credentials or create keys.
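
These steps can be sketched as three gcloud commands, printed here for review. The sketch assumes a service account `claude` in `my-project` and the `attribute.org` principal set as the member. The organization ID `org-1234` is hypothetical. It leaves out the roles Claude needs on your resources, because those depend on what Claude does.

```python
import shlex

# Example values: replace them with your own. The organization ID is hypothetical.
PROJECT_ID = "my-project"
ACCOUNT_NAME = "claude"
EMAIL = f"{ACCOUNT_NAME}@{PROJECT_ID}.iam.gserviceaccount.com"
MEMBER = (
    "principalSet://iam.googleapis.com/projects/123456789/locations/global"
    "/workloadIdentityPools/claude/attribute.org/org-1234"
)

commands = [
    # Create the dedicated service account.
    ["gcloud", "iam", "service-accounts", "create", ACCOUNT_NAME,
     f"--project={PROJECT_ID}"],
    # Enable the IAM Service Account Credentials API in the account's project.
    ["gcloud", "services", "enable", "iamcredentials.googleapis.com",
     f"--project={PROJECT_ID}"],
    # Bind the role on the service account's own IAM policy, not on the project.
    ["gcloud", "iam", "service-accounts", "add-iam-policy-binding", EMAIL,
     f"--project={PROJECT_ID}",
     "--role=roles/iam.workloadIdentityUser",
     f"--member={MEMBER}"],
]

for command in commands:
    print(shlex.join(command))
```

A binding on the project would let the federated identity act as every service account in that project.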

## Limit access outside your Google Cloud organization

By default, Claude can reach a resource in any project that grants the identity access, including a project outside your Google Cloud organization. To limit that reach, create a [Principal Access Boundary policy](https://docs.cloud.google.com/iam/docs/principal-access-boundary-policies) that lists your organization, folders, or projects. The policy is optional, so skip it if Claude should reach other organizations.

Check these limits before you create the policy:

* **Covered permissions**: Google Cloud blocks only [the permissions it lists](https://docs.cloud.google.com/iam/docs/pab-blocked-permissions) for the policy's enforcement version. The identity can still use an unlisted permission outside your organization.
* **Public resources**: the identity loses access to Google-owned public resources, such as BigQuery public datasets, unless you make it eligible for resources in the Google-owned organization.

You need `roles/iam.principalAccessBoundaryAdmin` on the organization to create the policy. To bind the policy, you need `roles/iam.principalAccessBoundaryUser` on the organization, plus a role for the principal set. [Bind the policy](https://docs.cloud.google.com/iam/docs/principal-access-boundary-policies-create) to the principal set that holds the identity Claude acts as:

* **Without a service account**: bind the policy to the workload identity pool's principal set, which holds all identities in the pool.
* **With a service account**: bind the policy to the principal set of the service account's project, and list that project in the policy, because Google's list of blocked permissions includes permissions on service accounts. The set holds all service accounts, workload identity pools, and Google Cloud agent identities in the project, so use a dedicated project or a binding condition on `principal.type` or `principal.subject`.

After you bind the policy, Google Cloud blocks covered permissions on resources that none of the identity's policies include, whatever roles those resources grant.
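
A simplified model may help you predict which calls the policy blocks. This sketch isn't Google's evaluation logic. It assumes one enforcement version for all policies and represents a resource by the project, folders, and organization above it. The resource names, the covered set, and `example.widgets.get` are hypothetical.

```python
# Hypothetical: look up the real list for your policy's enforcement version.
COVERED = {"storage.buckets.get"}

# One policy bound to the identity, listing a hypothetical organization.
POLICIES = [{"organizations/111"}]


def is_blocked(permission: str, ancestry: list[str], policies: list[set[str]]) -> bool:
    """Return True if the boundary blocks the call, whatever roles the resource grants."""
    if not policies:
        return False  # No policy is bound, so no boundary applies.
    if permission not in COVERED:
        return False  # The boundary doesn't block unlisted permissions.
    # One policy that includes the resource's project, folder, or organization is enough.
    return not any(node in policy for policy in policies for node in ancestry)


inside = ["projects/my-project", "organizations/111"]
outside = ["projects/other-project", "organizations/222"]

print(is_blocked("storage.buckets.get", inside, POLICIES))  # False
print(is_blocked("storage.buckets.get", outside, POLICIES))  # True
print(is_blocked("example.widgets.get", outside, POLICIES))  # False
```

A call the boundary doesn't block still needs an IAM grant to succeed.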

## Connect the identity in the console

**1. Open the Connect a Google Cloud identity dialog**

In **Cloud roles**, click **Connect a Google Cloud identity**.

**2. Enter the provider resource name**

In the **Workload identity provider** field, enter `//iam.googleapis.com/` followed by the provider's full name as Google reports it, for example `//iam.googleapis.com/projects/123456789/locations/global/workloadIdentityPools/claude/providers/agents`. Use the project number, not the project ID (find it on the project's dashboard in the Google Cloud console). The value is stored as you type it and is the token's audience.

**3. Name the service account, or leave the field empty**

In the **Service account to act as (optional)** field, enter the service account's email, for example `claude@my-project.iam.gserviceaccount.com`, if you chose the form with a service account. Leave the field empty to have Claude act as the federated identity itself. The connection is named after the service account, or after the provider's ID (the last part of its resource name) when there is none.
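
To catch a mistyped value before you submit the dialog, you can check both fields against the forms described in these steps. The patterns in this sketch are an approximation, not the console's own validation, and the helper name is hypothetical.

```python
import re

# Approximate patterns, written from the forms described on this page.
PROVIDER = re.compile(
    r"//iam\.googleapis\.com/projects/[0-9]+/locations/global"
    r"/workloadIdentityPools/[^/]+/providers/[^/]+"
)
SERVICE_ACCOUNT = re.compile(r"[^@\s]+@[^@\s]+\.iam\.gserviceaccount\.com")


def problems(provider: str, service_account: str = "") -> list[str]:
    """Return the names of the fields whose values don't match the expected form."""
    found = []
    if not PROVIDER.fullmatch(provider):
        found.append("provider")
    # An empty value is valid: Claude acts as the federated identity itself.
    if service_account and not SERVICE_ACCOUNT.fullmatch(service_account):
        found.append("service account")
    return found


TAIL = "/locations/global/workloadIdentityPools/claude/providers/agents"
by_number = "//iam.googleapis.com/projects/123456789" + TAIL
by_id = "//iam.googleapis.com/projects/my-project" + TAIL

print(problems(by_number, "claude@my-project.iam.gserviceaccount.com"))  # []
print(problems(by_id))  # ['provider']
print(problems(by_number, "my-project@appspot.gserviceaccount.com"))  # ['service account']
```

To look up a project number from the command line, run `gcloud projects describe my-project --format="value(projectNumber)"`.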

**4. Decide whether to block credential minting**

The **Block requests that mint new credentials** checkbox is selected by default. With it selected:

* [Agent Proxy](/docs/claude-tag/concepts/agent-identity#agent-proxy) refuses calls Claude makes with this identity to Google endpoints it recognizes as creating keys, tokens, or other credentials, even if IAM would allow the call. The block is best effort and doesn't replace least-privilege IAM. It may not catch some calls that create or read keys, passwords, or tokens.
* Requests to a list of services that deal in credentials are refused entirely. See [what the credential-minting block refuses](/docs/claude-tag/admins/federated-access/limits#what-the-credential-minting-block-refuses) on the limits page.
* On other services, tool calls to Google's Model Context Protocol (MCP) endpoints aren't checked. See [how to keep Claude off those endpoints](/docs/claude-tag/admins/federated-access/limits#google-mcp-endpoints-and-the-credential-minting-block).
* gRPC calls are refused, so tell Claude in the custom instructions to use the REST transport of client libraries such as Spanner, Bigtable, Firestore, and Pub/Sub.

If Claude needs one of the refused services, clear the checkbox and rely on your IAM grants alone. The token exchange itself, including acting as the service account, happens inside Agent Proxy and isn't affected by this checkbox or by the allowed hosts.

**5. Add the allowed Google hosts**

In the **Allowed Google hosts** field, enter the hosts Claude needs, for example `storage.googleapis.com`. Google API hosts serve every Google Cloud project, so read [Shared cloud hosts](/docs/claude-tag/admins/federated-access/limits#shared-cloud-hosts) before you choose them. Every host must be `googleapis.com`, a subdomain of it, or a subdomain of `clients6.google.com`. A wildcard as the leftmost label, such as `*.storage.googleapis.com`, matches any subdomain but not the name itself.

You can change the list later from the connection's [**Edit connection** dialog](/docs/claude-tag/admins/add-connections#set-allowed-websites), which you open from the connection's row on the **Claude's connectors** tab; see [Manage federated connections on the Connectors tab](/docs/claude-tag/admins/federated-access/overview#manage-federated-connections-on-the-connectors-tab).
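
The host rules can be sketched as two small checks. This is a model of the rules as described here, not the code Claude runs. It assumes lowercase hostnames and reads "any subdomain" as a subdomain at any depth. The helper names are hypothetical.

```python
def is_valid_entry(entry: str) -> bool:
    """Check an entry against the domains the field accepts."""
    # A wildcard counts only as the leftmost label.
    rest = entry[2:] if entry.startswith("*.") else entry
    if "*" in rest:
        return False
    return entry == "googleapis.com" or entry.endswith(
        (".googleapis.com", ".clients6.google.com")
    )


def matches(entry: str, host: str) -> bool:
    """Check whether an entry allows a request to host."""
    if entry.startswith("*."):
        # Keep the leading dot, so the bare name doesn't match.
        # Assumption: subdomains at any depth match.
        return host.endswith(entry[1:])
    return host == entry


print(is_valid_entry("clients6.google.com"))  # False
print(matches("*.storage.googleapis.com", "example-reports.storage.googleapis.com"))  # True
print(matches("*.storage.googleapis.com", "storage.googleapis.com"))  # False
```

If Claude needs both a name and its subdomains, add two entries.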

**6. Confirm the attribute condition**

Select the checkbox labeled **The provider's attribute condition requires the subject prefix shown above**. The **Connect identity** button stays disabled until you do. Select the checkbox only if the provider's attribute condition does one of the following, as described under [Create the pool and provider in Google Cloud](#create-the-pool-and-provider-in-google-cloud):

* Pins `assertion.sub` to one or more full subjects under your **Subject prefix**.
* At minimum, pins `assertion.sub` to your **Subject prefix** or, if you mapped it, `attribute.org` to your organization ID.

**7. Choose a bundle and connect**

Choose a bundle from the **Access bundle** list, or create one: click **New bundle** if the dialog shows it, enter a **Bundle name**, and click **Create bundle**. Then click **Connect identity**. This creates a [connection](/docs/claude-tag/admins/add-connections) in that bundle and lists the hosts you entered as its **Allowed hosts**. You can connect the same provider more than once, for example once with a service account and once without, as long as no two Google Cloud connections in one bundle share a host under **Allowed hosts**. Each connection applies wherever its bundle applies.

The **Cloud roles** table has **Role**, **Access bundle**, **Allowed hosts**, **Added**, and **Actions** columns. Each connection's name appears under **Role**, with the provider and a **Google Cloud** chip beneath it. When the connection acts as a service account, the service account is named there too. **Remove** is under **Actions**.

## Let agents use the identity

Claude uses the identity in the channels where its bundle applies, within the [limits for channels with guests and Slack Connect channels](/docs/claude-tag/admins/federated-access/limits#channels-with-guests-and-slack-connect-channels). A bundle you created in the connect dialog applies nowhere until you choose places; see [Manage federated connections on the Connectors tab](/docs/claude-tag/admins/federated-access/overview#manage-federated-connections-on-the-connectors-tab).

Claude also needs to know what the identity is for. Add a line like this to the scope's [custom instructions](/docs/claude-tag/admins/attach-to-scope#add-custom-instructions):

```text wrap theme={null}
Use the Cloud Storage JSON API at storage.googleapis.com to read the bucket example-reports. Google Cloud access is already set up.
```

[Agent Proxy](/docs/claude-tag/concepts/agent-identity#agent-proxy) exchanges the token and attaches the resulting Google credential to each request at the network boundary, outside the sandbox. Some Cloud Storage requests [don't work through the connection](/docs/claude-tag/admins/federated-access/limits#cloud-storage-requests-and-tools).

New threads pick up the connection on their own. In a thread already running, ask Claude to use Google Cloud. If Claude still can't, send [`@Claude !restart`](/docs/claude-tag/users/commands#restart-a-stuck-or-wrong-context-session) in that thread. Claude then continues from a fresh session with your organization's current configuration.

## Verify the connection

[Federated connections](/docs/claude-tag/admins/federated-access/limits#where-federated-connections-work) work only in agent sessions, such as a Slack channel. A test from a personal session, such as a direct message with `@Claude`, won't work.

In a channel where the identity's connection applies, start a new thread and ask Claude to run a connectivity check. The check reads a bucket's metadata, so the identity needs the `storage.buckets.get` permission on the bucket, and `storage.googleapis.com` must be under the connection's **Allowed hosts**. Send Claude this prompt, replacing `example-reports` with a bucket the identity can read:

```text wrap theme={null}
@Claude Connectivity check for this channel's Google Cloud connection. Please run exactly:

curl -sS -o /tmp/resp.txt -w '%{http_code}' https://storage.googleapis.com/storage/v1/b/example-reports

and tell me the HTTP status code it prints, then paste the contents of /tmp/resp.txt.
```

A status of 200 with a JSON body whose `kind` is `storage#bucket` means the token exchange and the API call both worked.

For log evidence, enable Data Access audit logs beforehand for the Security Token Service API, for Cloud Storage, and, with a service account, for the IAM Service Account Credentials API, because Google keeps them off by default. The Security Token Service entry records the token exchange. If Google refuses the exchange, the entry can show the reason, which Claude's own error doesn't show. Google [doesn't log every refused exchange](/docs/claude-tag/admins/federated-access/troubleshooting#google-cloud-refuses-the-token-exchange), so a missing entry doesn't mean that no token was sent. The Cloud Storage entry shows the caller as the service account, or as the federated identity with the agent's full subject.
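
This sketch expresses the pass condition in code and prints gcloud commands that read recent log entries for each API. It assumes that the pool, the bucket, and the service account are all in `my-project`; if they aren't, pass each one's own project. The helper names and the sample body are hypothetical.

```python
import json
import shlex


def check_passed(status: int, body: str) -> bool:
    """True only for status 200 with a JSON body whose kind is storage#bucket."""
    if status != 200:
        return False
    try:
        payload = json.loads(body)
    except json.JSONDecodeError:
        return False
    return isinstance(payload, dict) and payload.get("kind") == "storage#bucket"


def read_logs(service: str, project: str) -> str:
    """Return a command that lists the last hour of audit entries for one service."""
    return shlex.join([
        "gcloud", "logging", "read", f'protoPayload.serviceName="{service}"',
        f"--project={project}",
        "--freshness=1h",
        "--format=json",
    ])


# Hypothetical, shortened response body.
print(check_passed(200, '{"kind": "storage#bucket", "name": "example-reports"}'))  # True

# Assumption: all three services log to the same project.
for service in ("sts.googleapis.com", "iamcredentials.googleapis.com", "storage.googleapis.com"):
    print(read_logs(service, "my-project"))
```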

If Claude reports that the request was refused, check these causes first:

* A token refused by your provider usually means the attribute condition didn't accept it. Check the organization ID in the condition, then the issuer URL and the allowed audience.
* A permission error on the API call means the role grant is missing or too narrow, or a [VPC Service Controls perimeter](#allow-the-connection-through-a-vpc-service-controls-perimeter) refused the call.

See [Troubleshoot federated agent access](/docs/claude-tag/admins/federated-access/troubleshooting) for the errors Claude shows and the other causes.

## Disconnect an identity

To disconnect an identity, click **Remove** in the identity's row of the **Cloud roles** table, then **Remove role** in the confirmation. Claude stops using the identity within about a minute, in existing threads as well as new ones, and the connection is removed from its bundle.

A Google credential from an earlier exchange stays valid with Google until it expires. To end the trust on the Google side as well, delete the provider or remove the IAM bindings. If you added [VPC Service Controls rules](#allow-the-connection-through-a-vpc-service-controls-perimeter) for the identity, remove the ones that nothing else uses.
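
The two Google-side options can be sketched as gcloud commands, printed here for review. The sketch assumes a pool `claude`, a provider `agents`, and a service account `claude` in `my-project`, with the `attribute.org` principal set as the member. The organization ID `org-1234` is hypothetical.

```python
import shlex

# Example values: replace them with your own. The organization ID is hypothetical.
PROJECT_ID = "my-project"
EMAIL = f"claude@{PROJECT_ID}.iam.gserviceaccount.com"
MEMBER = (
    "principalSet://iam.googleapis.com/projects/123456789/locations/global"
    "/workloadIdentityPools/claude/attribute.org/org-1234"
)

# Option 1: delete the provider, which ends token exchanges through it.
delete_provider = [
    "gcloud", "iam", "workload-identity-pools", "providers", "delete", "agents",
    f"--project={PROJECT_ID}",
    "--location=global",
    "--workload-identity-pool=claude",
]

# Option 2: keep the provider and remove the binding on the service account.
remove_binding = [
    "gcloud", "iam", "service-accounts", "remove-iam-policy-binding", EMAIL,
    f"--project={PROJECT_ID}",
    "--role=roles/iam.workloadIdentityUser",
    f"--member={MEMBER}",
]

for command in (delete_provider, remove_binding):
    print(shlex.join(command))
```

If another connection uses the same provider, remove the bindings instead, because deleting the provider stops that connection too. Without a service account, remove the bindings on each resource.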

## Allow the connection through a VPC Service Controls perimeter

If a project that the connection uses is inside a [VPC Service Controls](https://docs.cloud.google.com/vpc-service-controls/docs/overview) perimeter, the perimeter can refuse Claude's requests. For each request in the table, check whether its project is inside a perimeter that restricts the API. If it is, add an [ingress rule](https://docs.cloud.google.com/vpc-service-controls/docs/ingress-egress-rules) to that perimeter.

| Request | API | Project | Identity to allow |
| :- | :- | :- | :- |
| Exchange Claude's token | `sts.googleapis.com` | The workload identity pool's project | Any identity (`ANY_IDENTITY`) |
| Act as the service account, if the connection names one | `iamcredentials.googleapis.com` | The service account's project | The federated identity |
| Call a Google API | The API Claude calls, such as `storage.googleapis.com` | The project that holds the resource | The service account, or the federated identity if the connection doesn't name a service account |

Use these settings in the ingress rules:

* **Federated identity**: enter the same `principal://` or `principalSet://` member that you [granted access to](#grant-access). If a rule names individual agents, update it when you add an agent or [an agent's ID changes](#create-the-pool-and-provider-in-google-cloud).
* **Source**: allow any source (an access level of `*`). An access level for [Anthropic's published IP addresses](/docs/claude-tag/admins/network-requirements) doesn't admit Claude's requests, because they reach your perimeter from inside Google Cloud. They come from more than one Google Cloud project that Anthropic owns. The projects can change without notice, so don't admit them by number.
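
For a connection that names a service account, the three rules might look like the output of this sketch. It assumes that the pool and the service account share project `123456789`. The resource project `987654321`, the organization ID `org-1234`, and the helper name are hypothetical. Compare the output with Google's ingress rule reference before you apply it.

```python
import json
from typing import Optional

# Example values: the organization ID and the second project number are hypothetical.
FEDERATED = (
    "principalSet://iam.googleapis.com/projects/123456789/locations/global"
    "/workloadIdentityPools/claude/attribute.org/org-1234"
)
SERVICE_ACCOUNT = "serviceAccount:claude@my-project.iam.gserviceaccount.com"


def ingress_rule(service: str, project_number: str, identity: Optional[str]) -> dict:
    """Build one ingress rule. identity=None allows any identity."""
    ingress_from = {"sources": [{"accessLevel": "*"}]}  # Any source.
    if identity is None:
        ingress_from["identityType"] = "ANY_IDENTITY"
    else:
        ingress_from["identities"] = [identity]
    return {
        "ingressFrom": ingress_from,
        "ingressTo": {
            # "*" allows every method of the service.
            "operations": [{"serviceName": service, "methodSelectors": [{"method": "*"}]}],
            "resources": [f"projects/{project_number}"],
        },
    }


rules = [
    ingress_rule("sts.googleapis.com", "123456789", None),
    ingress_rule("iamcredentials.googleapis.com", "123456789", FEDERATED),
    ingress_rule("storage.googleapis.com", "987654321", SERVICE_ACCOUNT),
]
print(json.dumps(rules, indent=2))
```

Each rule belongs in the perimeter that holds its project. The `--set-ingress-policies` flag of `gcloud access-context-manager perimeters update` replaces the perimeter's ingress rules, so merge these with the existing rules first.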

If one request uses resources both inside and outside the perimeter, such as a BigQuery job outside it that reads a dataset inside it, also add an [egress rule](https://docs.cloud.google.com/vpc-service-controls/docs/ingress-egress-rules). Allow only the identity that calls the Google API, and only the API and the outside project that the request uses. The rule lets that identity move data out of the perimeter to that project, within its IAM roles.
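
For the BigQuery case, a narrow egress rule might look like the output of this sketch. It assumes that a service account calls the API. The outside project number `555555555` is hypothetical.

```python
import json

# The identity that calls the Google API, here the example service account.
CALLER = "serviceAccount:claude@my-project.iam.gserviceaccount.com"
# Hypothetical number of the outside project that runs the BigQuery job.
OUTSIDE_PROJECT_NUMBER = "555555555"

egress_rule = {
    # One identity, not an identity type.
    "egressFrom": {"identities": [CALLER]},
    "egressTo": {
        # One API.
        "operations": [
            {"serviceName": "bigquery.googleapis.com", "methodSelectors": [{"method": "*"}]},
        ],
        # One outside project, not "*".
        "resources": [f"projects/{OUTSIDE_PROJECT_NUMBER}"],
    },
}

print(json.dumps([egress_rule], indent=2))
```

Without a service account, use the federated identity's `principal://` or `principalSet://` member as the caller.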

A perimeter change can take up to 30 minutes to take effect. To confirm the rules work, ask Claude to run the request that failed.

### What each VPC Service Controls ingress rule allows

* **Exchange Claude's token**: anyone can send a token to any workload identity pool in the project, because Google [requires this rule to allow any identity](https://docs.cloud.google.com/iam/docs/secure-iam-vpc-sc). Each pool's provider still decides which tokens to accept. Before you add the rule, check that Claude's provider has its [attribute condition](#create-the-pool-and-provider-in-google-cloud) and that every other provider in the project accepts only tokens you trust. To keep other pools out of the rule, put Claude's pool in a project of its own.
* **Act as the service account**: the federated identity can ask for credentials for service accounts in the project. IAM still decides which service accounts it can act as.
* **Call a Google API**: the identity can call that API in the project. Its IAM roles still decide what it can read or change. To allow less, limit the rule to [specific methods](https://docs.cloud.google.com/vpc-service-controls/docs/supported-method-restrictions) where Google supports it.

The last two rules admit the identity from any network, so the perimeter doesn't stop someone who steals its credentials. If you use a service account, don't create keys for it.

## Common errors

Two messages are common while you connect an identity:

* **A message that a connection "already covers" a host "in this bundle"**: another Google Cloud connection in the bundle you chose already has that host under **Allowed hosts**, so Claude would never use the new connection for it. Remove the shared host or choose another bundle.
* **A rejected Workload identity provider or Service account to act as value**: the value doesn't match the form the field describes, usually because the resource name carries the project ID instead of the project number, or the service account is a default one.

For other dialog messages, see [Troubleshoot federated agent access](/docs/claude-tag/admins/federated-access/troubleshooting).

If Claude reports HTTP 403 with a reason that starts with [`request blocked: federated connections work only in agent sessions`](/docs/claude-tag/admins/federated-access/troubleshooting#request-blocked-federated-connections-work-only-in-agent-sessions), the request came from a personal session, such as a direct message with `@Claude`. A personal session runs under a person's own account. [Federated connections](/docs/claude-tag/admins/federated-access/limits#where-federated-connections-work) work only in agent sessions, so test again from a new thread in a Slack channel where the connection [applies](/docs/claude-tag/admins/attach-to-scope#how-scopes-inherit).

## Related resources

* [Give Claude access](/docs/claude-tag/admins/add-connections): the bundle and connection model
* [Attach a bundle to a scope](/docs/claude-tag/admins/attach-to-scope): where an identity connection applies
* [Identity token reference](/docs/claude-tag/admins/federated-access/token-reference): every claim in the token, lifetimes, and key rotation
* [Limits](/docs/claude-tag/admins/federated-access/limits): what the credential-minting block refuses, and the other limits for Google Cloud identities
* [Troubleshoot federated agent access](/docs/claude-tag/admins/federated-access/troubleshooting): console and runtime errors for every connection type
* [BigQuery](/docs/claude-tag/admins/connections/bigquery): the stored-key alternative for one Google service