# Limits for federated agent access
Source: https://claude.com/docs/claude-tag/admins/federated-access/limits

Counts, lengths, lifetimes, and unsupported configurations for Claude Tag's federated agent access: gateways, AWS roles, Google Cloud identities, and authorization servers.

This page collects the fixed limits of Federated agent access in one place.

## Where federated connections work

Federated connections are available to Claude in Slack channels, where it acts under your organization's [agent identity](/docs/claude-tag/concepts/agent-identity). They aren't available in one-to-one direct messages from members who have connected a Claude account, because those conversations run on the member's own claude.ai account. They also need an Anthropic-hosted environment; Claude can't use them in a [self-hosted environment](/docs/claude-tag/concepts/security-and-data).

### Channels with guests and Slack Connect channels

The [**How should Claude work in channels with guests**](/docs/claude-tag/admins/restrict-access#restrict-guest-channels) setting decides whether Claude answers in a channel that includes a Slack guest, or in a [Slack Connect channel](/docs/claude-tag/admins/restrict-access#slack-connect-channels), which is a channel shared with another company. To let Claude use a federated connection in these channels, attach the connection's [bundle](/docs/claude-tag/concepts/glossary#access-bundle) as follows, without limiting it to certain kinds of channel.

A channel created at the Enterprise Grid organization level counts as shared across workspaces, even if it appears in only one.

In a channel that isn't shared across workspaces in your Enterprise Grid:

* **With a guest under Channel only, or in Slack Connect**: [attach the bundle directly to the channel](/docs/claude-tag/admins/attach-to-scope#attach-to-a-channel). A bundle inherited from the workspace or the **Slack** page isn't enough. Neither is a [channel rule](/docs/claude-tag/admins/attach-to-scope#attach-a-bundle-to-channels-by-name), even one set for these channels. Tell Claude about the connection in the channel's own [custom instructions](/docs/claude-tag/admins/attach-to-scope#add-custom-instructions), because inherited instructions don't apply.
* **With a guest under Full access, outside Slack Connect**: attach the bundle to the channel, its workspace, or the **Slack** page. A channel rule isn't enough.

With a guest under **Channel only**, or in Slack Connect, a [routine](/docs/claude-tag/concepts/glossary#routine) can be refused an identity token even when the bundle is attached directly to the channel. Set up a routine that needs a federated connection in a channel that has no guests and isn't shared, and attach the bundle directly to that channel.

In a channel [shared across workspaces in your Enterprise Grid](/docs/claude-tag/admins/restrict-access#channels-shared-across-workspaces-in-your-enterprise-grid) but not with another company:

* **Under Channel only, with or without a guest**: Claude can't use federated connections, even from a bundle attached directly to the channel.
* **With a guest under Full access**: attach the bundle to the **Slack** page, which also applies it in other channels. Tell Claude about the connection in that page's custom instructions.
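
The attachment rules above can be sketched as a lookup that returns where a bundle has to be attached. This is a minimal restatement of this page, not product code. The function, its parameters, and the scope labels are hypothetical names, and it returns `None` for combinations this section doesn't describe.

```python
from typing import Optional


# Hypothetical helper: all names and labels here are illustrative.
def bundle_scopes(
    shared_in_grid: bool,  # shared across workspaces in your Enterprise Grid
    slack_connect: bool,   # shared with another company
    has_guest: bool,
    guest_mode: str,       # "channel_only" or "full_access"
) -> Optional[set]:
    """Return the scopes where attaching the bundle works.

    An empty set means Claude can't use federated connections there.
    None means this section doesn't cover the combination.
    """
    if not shared_in_grid:
        if slack_connect or (has_guest and guest_mode == "channel_only"):
            return {"channel"}
        if has_guest and guest_mode == "full_access":
            return {"channel", "workspace", "slack_page"}
        return None
    if slack_connect:
        return None
    if guest_mode == "channel_only":
        return set()  # applies with or without a guest
    if has_guest and guest_mode == "full_access":
        return {"slack_page"}
    return None


print(bundle_scopes(False, True, False, "full_access"))  # {'channel'}
print(bundle_scopes(True, False, False, "channel_only"))  # set()
```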

> [!WARNING]
>
> Where Claude can use a federated connection, it can use it for anyone it answers there, including guests and the other company's people. The [identity token](/docs/claude-tag/admins/federated-access/token-reference#claims) doesn't name the person who asked, so grant that channel's agent only the access you'd give everyone in the channel.
>
> * **Other items in the bundle**: the same people can have Claude use the bundle's other connectors and repositories, so attach a bundle that holds only what they may use.
> * **Instructions**: the same people can have Claude repeat the instructions it follows there, so include only what they may know.
> * **Public channels shared across workspaces**: [sessions in other channels can use the same agent ID](/docs/claude-tag/admins/federated-access/token-reference#subject), so grant that agent only the access you'd give everyone in those channels too.

## Identity token

| Limit | Value |
| :- | :- |
| Token lifetime | 10 minutes. Tokens can't be revoked before they expire. When you remove a gateway, Claude stops using it at once. When you remove a cloud role or authorization server, Claude stops using it within about a minute (current behavior, may change). A token issued before the removal stays valid until it expires. |
| New tokens | Your organization's agents can request 1,000 tokens at once, then 200 a minute, counted across all connections (current behavior, may change). Past that, a request that needs a new token can fail with [HTTP 503](/docs/claude-tag/admins/federated-access/troubleshooting#credential-injection-temporarily-unavailable-retry-the-request). |
| Signing algorithm | ES256 only. |
| Claims | See the [identity token reference](/docs/claude-tag/admins/federated-access/token-reference#claims); verifiers must ignore claims they don't recognize. |
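
One way to estimate when the new-token limit applies is to model it as a token bucket that holds 1,000 tokens and refills at 200 a minute. The bucket model and the continuous refill are assumptions for planning, not a description of how the limit is enforced, and `TokenBudget` is a hypothetical name.

```python
# Hypothetical planning model: assumes a token bucket with continuous refill.
class TokenBudget:
    def __init__(self, burst: int = 1000, per_minute: int = 200):
        self.burst = burst
        self.per_minute = per_minute
        self.available = float(burst)
        self.updated = 0.0  # seconds

    def try_issue(self, now: float) -> bool:
        """Return False when a request for a new token could fail with 503."""
        refill = (now - self.updated) * self.per_minute / 60
        self.available = min(self.burst, self.available + refill)
        self.updated = now
        if self.available < 1:
            return False
        self.available -= 1
        return True


budget = TokenBudget()
at_start = sum(budget.try_issue(0) for _ in range(1200))
a_minute_later = sum(budget.try_issue(60) for _ in range(300))
print(at_start, a_minute_later)  # 1000 200
```

A single budget stands in for the whole organization, because the limit is counted across all connections.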

## Gateways

| Limit | Value |
| :- | :- |
| Registered addresses per organization | 5, counting gateways and authorization-server audience addresses together. |
| Token reuse | Claude reuses a token for a session's requests to the same gateway for about five minutes, half the token's lifetime, or until the gateway answers 401 to it (current behavior, may change). A busy session can use many tokens at the same time, so a gateway sees both repeated and new `jti` values. |
| Gateway address | An HTTPS host name only, with no path, port, query, or trailing slash. The host name needs a domain, like `gateway.example.com`, uses only letters, numbers, hyphens, and dots, and has at most 253 characters (current behavior, may change). The console rejects an IP address, a private-network name, an Anthropic-owned host, or a host cloud providers use for token exchange, and names the reason. The connection check also refuses a host name that resolves to a private address. |
| [Allowed websites](/docs/claude-tag/admins/add-connections#set-allowed-websites) on the gateway's connection | Exactly the gateway's host, the only host Claude sends the token to. It can't be widened or given a wildcard. |
| Connection check | Runs only against an HTTPS host with no path. The console sends two `POST` requests to the address, each with an empty body and a test token, doesn't follow redirects, and can take up to a minute. [Connect a gateway](/docs/claude-tag/admins/federated-access/connect-a-gateway) lists the expected responses. The console refuses a check that runs many times in quick succession and says how long to wait. |
| Same address twice in one organization | Entering an address that is already registered runs the connection check again (unless you skip it) without changing the stored result, then moves to the bundle step. The run counts toward the check limit. |
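
The format rules for a gateway address can be checked before you open the console. This sketch assumes the address is written with an `https://` prefix, and the function name and messages are hypothetical. It covers only the format rules; it doesn't detect private-network names, Anthropic-owned hosts, token exchange hosts, or names that resolve to a private address.

```python
import ipaddress
import re
from typing import Optional


# Hypothetical pre-check; the console's own validation is authoritative.
def gateway_address_problem(address: str) -> Optional[str]:
    """Return a reason the address breaks a format rule, or None."""
    scheme = "https://"  # assumption: the address includes the scheme
    if not address.startswith(scheme):
        return "must use HTTPS"
    host = address[len(scheme):]
    if len(host) > 253:
        return "host name is longer than 253 characters"
    # Rejects ":", "/", and "?", so a port, path, query, or trailing slash fails.
    if not re.fullmatch(r"[A-Za-z0-9.-]+", host):
        return "host name only: letters, numbers, hyphens, and dots"
    try:
        ipaddress.ip_address(host)
        return "IP addresses aren't accepted"
    except ValueError:
        pass  # not an IP address, so keep checking
    if "." not in host.strip("."):
        return "host name needs a domain"
    return None


print(gateway_address_problem("https://gateway.example.com"))  # None
print(gateway_address_problem("https://gateway"))  # host name needs a domain
```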

## AWS roles

| Limit | Value |
| :- | :- |
| **Role ARN** | A commercial-partition IAM role, `arn:aws:iam::<account>:role/<name>`. AWS GovCloud and AWS China roles aren't supported. |
| **Allowed AWS hosts** | Hosts ending in `.amazonaws.com` only, for example `s3.us-east-1.amazonaws.com` or `*.amazonaws.com`. |
| Role session | 1 hour. The exchange doesn't ask for a longer session, so raising the role's maximum session duration has no effect. Claude can reuse a role session's credentials for the same agent until shortly before they expire. If AWS keeps answering requests with 403, Claude signs in again within about five minutes (current behavior, may change). An agent can have several role sessions at the same time. |
| Token audience | `sts.amazonaws.com`, the same for every organization. Condition the trust policy on the `sub` claim as well as the audience; see [Authorize on the subject](/docs/claude-tag/admins/federated-access/token-reference#authorize-on-the-subject). |
| One connection per role | A role can be connected once in your organization. |
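
Because the audience is the same for every organization, an audience condition alone doesn't single out your agents. This sketch builds a trust policy that conditions on both `aud` and `sub`. The issuer is `identity.anthropic.com/agents`, including the `/agents` path. The account ID and subject are hypothetical placeholders; take the real subject from the identity token reference.

```python
import json


def trust_policy(account: str, issuer: str, subject: str) -> dict:
    """Build a web identity trust policy that checks both aud and sub."""
    return {
        "Version": "2012-10-17",
        "Statement": [{
            "Effect": "Allow",
            "Principal": {
                "Federated": f"arn:aws:iam::{account}:oidc-provider/{issuer}"
            },
            "Action": "sts:AssumeRoleWithWebIdentity",
            "Condition": {
                "StringEquals": {
                    # Shared by every organization, so not enough by itself.
                    f"{issuer}:aud": "sts.amazonaws.com",
                    # Narrows the role to one agent's full subject.
                    f"{issuer}:sub": subject,
                }
            },
        }],
    }


# Hypothetical values: replace the account ID and subject with your own.
policy = trust_policy("111122223333", "identity.anthropic.com/agents", "EXAMPLE_SUBJECT")
print(json.dumps(policy, indent=2))
```

AWS requires every key in a condition block to match, so a token with the right audience and another subject is refused.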

## Google Cloud identities

| Limit | Value |
| :- | :- |
| **Workload identity provider** | The full resource name of a provider in a workload identity pool under a numeric project, `//iam.googleapis.com/projects/<number>/locations/global/workloadIdentityPools/<pool>/providers/<provider>`. Workforce identity pools aren't supported. |
| **Service account to act as** | Optional. A service account, `<name>@<project>.iam.gserviceaccount.com`. Default compute and App Engine service accounts aren't accepted. Leave it empty to call Google Cloud as the federated identity itself. |
| **Allowed Google hosts** | `googleapis.com`, a subdomain of it, or a subdomain of `clients6.google.com`. |
| OAuth scope | `https://www.googleapis.com/auth/cloud-platform`, always, with no setting to change it. On Google Cloud APIs, IAM decides what the credential can do. An API that needs an OAuth scope of its own answers 403 whatever IAM allows; see [The cloud API answers 403 after a successful exchange](/docs/claude-tag/admins/federated-access/troubleshooting#the-cloud-api-answers-403-after-a-successful-exchange). |
| **Block requests that mint new credentials** | On by default. When on, requests to Google's credential-minting and credential-delivering endpoints are refused, including over gRPC; see [What the credential-minting block refuses](#what-the-credential-minting-block-refuses). The block is best effort and doesn't replace least-privilege IAM. |
| Google Cloud connections in one bundle | No two Google Cloud connections in the same bundle can cover the same host under **Allowed hosts**, whatever their providers or service accounts. A wildcard such as `*.googleapis.com` covers every subdomain but not `googleapis.com` itself. The same provider can be connected again with different hosts, or in another bundle. |
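
The rule for connections in one bundle comes down to whether two host lists overlap. A minimal sketch, assuming a wildcard matches by suffix (so it also covers nested subdomains), could look like this. Both function names are hypothetical.

```python
# Hypothetical helpers; assumes "*." matches any subdomain by suffix.
def covers(pattern: str, host: str) -> bool:
    if pattern.startswith("*."):
        # Keep the leading dot so the bare domain doesn't match.
        return host.endswith(pattern[1:])
    return pattern == host


def hosts_conflict(first: list, second: list) -> bool:
    """Return True if two connections cover a host in common."""
    return any(covers(a, b) or covers(b, a) for a in first for b in second)


print(hosts_conflict(["*.googleapis.com"], ["storage.googleapis.com"]))  # True
print(hosts_conflict(["*.googleapis.com"], ["googleapis.com"]))  # False
```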

### What the credential-minting block refuses

With **Block requests that mint new credentials** on, Agent Proxy refuses these requests before they reach Google, whatever IAM would allow (current behavior, may change):

* Every request to these services, whether the service is named in the host or in the path: Security Token Service, IAM, IAM Service Account Credentials, API Keys, Firebase Authentication (Identity Toolkit and Secure Token), Cloud Workstations, Cloud SQL Admin, AlloyDB, Connect Gateway, GKE Hub, Certificate Authority Service, Public Certificate Authority, Identity-Aware Proxy, Apigee, Secret Manager, Parameter Manager, OS Login, Cloud Shell, Cloud Identity, the Google Workspace Admin SDK, Android Enterprise (Google Play EMM), Android Management, Cloud KMS, Cloud Tasks, Cloud Scheduler, Eventarc, Workflows and Workflow Executions, API Gateway, Application Integration, Deployment Manager, Cloud Build, Cloud Composer, Dataform, AI Platform Training and Prediction, Google Kubernetes Engine, Backup for GKE, Backup and DR, Migrate to Virtual Machines, Dataproc, OS Config, Dialogflow, Storage Transfer Service, BigQuery Data Transfer Service, and Vertex AI Workbench.
* On every other Google service, methods whose response carries a credential or signature, matched by method name. Examples include `generate`, `refresh`, `exchange`, `fetch`, or `acquire` methods ending in `Token`, `Cert`, `Certificate`, `Credential`, `Credentials`, `Url`, `Secret`, `Password`, `Key`, `Wallet`, or `AuthCode`, as well as `exchangeAppAttestAssertion` and `exchangeAppAttestAttestation`.
* Signing methods: `sign`, `signJwt`, `signBlob`, `signSshPublicKey`, and their `asymmetric`, `mac`, and `raw` forms.
* `show`, `reset`, or `retrieve` methods ending in `Credential`, `Credentials`, `Password`, `Secret`, `SecretKey`, or `AuthorizationCode`, plus `add` or `import` methods ending in `PublicKey`, `addAuthToken`, `addTokenAuthUser`, and methods starting with `signUp` or `signIn`.
* `setIamPolicy` on any resource, and Compute Engine `setMetadata`, `setCommonInstanceMetadata`, `updatePerInstanceConfigs`, `patchPerInstanceConfigs`, `createInstances`, `setInstanceTemplate`, `adoptInstances`, instance updates, instance settings writes, managed instance group creation and updates, and resize request creation.
* Cloud Storage JSON API requests that create HMAC keys, or that use `POST`, `PUT`, or `PATCH` on IAM or ACL settings.
* Cloud Storage requests with a query parameter whose name contains `action`, including XML API requests for HMAC keys. To list, update, or delete HMAC keys, use the JSON API.
* `POST` requests whose whole path is `/`, `/upload`, `/download`, or `/resumable`, on a Google API host other than `BUCKET_NAME.storage.googleapis.com`. To delete several Cloud Storage objects at once, make sure that the connection's **Allowed hosts** cover the host you use:
  * **Through a regional endpoint**: put the bucket name in the path, as in `POST https://storage.us-central1.rep.googleapis.com/BUCKET_NAME?delete`.
  * **From a bucket named `upload`, `download`, or `resumable`**: use the bucket's own host, as in `POST https://upload.storage.googleapis.com/?delete`.
* IAM service account key creation and upload, and creating or listing Firestore user credentials (`userCreds`).
* Reads of API Keys `keyString`, Memorystore `authString`, and Memorystore for Redis Cluster auth tokens.
* Pub/Sub subscription creation, update, and `modifyPushConfig`, and Cloud Monitoring uptime check creation and changes.
* Requests to the `aiplatform` API for extensions, and requests to the `ces` API other than a `POST` that runs a session.
* Google's OAuth 2.0 token endpoint (`oauth2.googleapis.com/token`), HTTP batch requests (a path that starts with `/batch`; send each call separately instead), and any request framed as gRPC, gRPC-Web, or `$rpc`.
* Requests with a form body, such as a `POST` sent as `application/x-www-form-urlencoded` or `multipart/form-data`, and requests with a body on a method other than `POST`, `PUT`, or `PATCH`.
* Requests with a `$httpMethod`, `$req`, `$ct`, or `$httpHeaders` query parameter, a broken percent escape, or a `;` or double-encoded slash (`%252F`) in the path.

The block is best effort: it may not catch some calls that create or read keys, passwords, or tokens, or that change who has access. For example, on services that it doesn't refuse entirely, it [doesn't check tool calls to Google's MCP endpoints](#google-mcp-endpoints-and-the-credential-minting-block). Those calls can do the same thing as a listed request.

On services that the block doesn't refuse entirely, reads such as `getIamPolicy`, `testIamPermissions`, and `tokeninfo` pass, and so does Bigtable's `generateConsistencyToken`, which returns no credential. If Claude needs one of the refused services, remove the identity in the **Cloud roles** table, connect it again with the **Block requests that mint new credentials** checkbox cleared, and rely on IAM alone.
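
To get a rough idea of whether a method name falls under the block, you can turn the naming patterns listed above into regular expressions. This is an approximation, not Agent Proxy's matcher. It covers the method-name patterns and `setIamPolicy` only, the function name is hypothetical, and it leaves out the `asymmetric`, `mac`, and `raw` forms of the signing methods.

```python
import re

# Approximation of the method-name patterns on this page, not the real rules.
PATTERNS = [
    r"(generate|refresh|exchange|fetch|acquire)\w*"
    r"(Token|Cert|Certificate|Credentials?|Url|Secret|Password|Key|Wallet|AuthCode)",
    r"(show|reset|retrieve)\w*"
    r"(Credentials?|Password|Secret|SecretKey|AuthorizationCode)",
    r"(add|import)\w*PublicKey",
    r"(signUp|signIn)\w*",
]
EXACT = {
    "sign", "signJwt", "signBlob", "signSshPublicKey", "setIamPolicy",
    "addAuthToken", "addTokenAuthUser",
    "exchangeAppAttestAssertion", "exchangeAppAttestAttestation",
}
EXEMPT = {"generateConsistencyToken"}  # matches a pattern, returns no credential


def likely_refused(method: str) -> bool:
    """Hypothetical helper: guess from the method name alone."""
    if method in EXEMPT:
        return False
    return method in EXACT or any(re.fullmatch(p, method) for p in PATTERNS)


print(likely_refused("setIamPolicy"))  # True
print(likely_refused("getIamPolicy"))  # False
```

A `False` result doesn't mean the request passes, because the service, path, and body rules still apply.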

### Google MCP endpoints and the credential-minting block

Some Google APIs also serve a Model Context Protocol (MCP) endpoint, such as `https://bigquery.googleapis.com/mcp`. The credential-minting block doesn't check which tool Claude calls there. Unless [the block refuses the whole service](#what-the-credential-minting-block-refuses), Claude can call the tools that IAM allows, including ones that create or read credentials or run commands.

To keep Claude from calling these tools with your Google Cloud identities, use these controls together on each Google Cloud connection that applies in the channel:

* **IAM**: don't grant the federated identity or its service account the `mcp.tools.call` permission. Roles such as **MCP Tool User** (`roles/mcp.toolUser`), **Owner**, and **Editor** include it.
* **Allowed hosts**: in the connection's [**Edit connection** dialog](/docs/claude-tag/admins/federated-access/overview#manage-federated-connections-on-the-connectors-tab), list the host of each service that Claude needs, instead of `*.googleapis.com` or `www.googleapis.com`.
* **Path prefixes**: a service's MCP endpoint can share a host with its REST API. In the same dialog, list the REST paths that Claude needs on each of the connection's hosts. Include the API version, as in `/bigquery/v2/` or `/storage/v1/`, because a shorter prefix such as `/storage/` can cover an MCP endpoint too. Uploads and downloads have their own paths, such as `/upload/storage/v1/`, `/download/storage/v1/`, and `/resumable/upload/bigquery/v2/`.

If you remove the identity and connect it again, the new connection has no **Path prefixes** limits until you set them again.

With path prefixes on `storage.googleapis.com`, the Cloud Storage JSON API can't find objects with a slash in their name. For those objects, also list the bucket's XML API path, such as `/example-reports/`, and have Claude use the XML API. Keep the trailing slash, because `/example-reports` also matches other buckets, such as `example-reports-private`. With the slash, the prefix doesn't cover a bulk delete sent to `/example-reports?delete`, so have Claude delete objects one at a time.
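
The effect of the trailing slash is easier to see in a small sketch. It assumes that a prefix is a plain string match on the start of the URL's path, ignoring the query. The function name and the object name `may.csv` are hypothetical.

```python
from urllib.parse import urlsplit


# Hypothetical helper; assumes a plain "starts with" match on the path.
def path_allowed(url: str, prefixes: list) -> bool:
    path = urlsplit(url).path  # drops the query, such as "?delete"
    return any(path.startswith(prefix) for prefix in prefixes)


host = "https://storage.googleapis.com"
other_bucket = f"{host}/example-reports-private/may.csv"

print(path_allowed(other_bucket, ["/example-reports"]))   # True
print(path_allowed(other_bucket, ["/example-reports/"]))  # False
# The bulk delete path has no trailing slash, so the stricter prefix misses it.
print(path_allowed(f"{host}/example-reports?delete", ["/example-reports/"]))  # False
```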

## Shared cloud hosts

A host such as `s3.us-east-1.amazonaws.com` or `storage.googleapis.com` serves every customer of that cloud, so the allowed hosts limit which services Claude calls, not which accounts or projects it reaches.

* **AWS roles**: Claude can reach a resource in another AWS account when the role's permissions policy and that resource's policy both allow it. To keep the role inside your organization, name your own resources in the policy or add an `aws:ResourceOrgID` condition. For S3, you can also allow only your bucket's host, such as `example-reports.s3.us-west-2.amazonaws.com`.
* **Google Cloud identities**: Claude can reach a resource in any project that grants the identity access, including a project outside your organization. To limit that reach for the permissions Google lists, [bind a Principal Access Boundary policy](/docs/claude-tag/admins/federated-access/gcp#limit-access-outside-your-google-cloud-organization). Allow only the hosts of the services Claude needs.
* **Provider-wide wildcards**: `*.amazonaws.com` and `*.googleapis.com` allow every host under that domain, including hosts the channel's [environment](/docs/claude-tag/concepts/glossary#environment) doesn't allow. Check each connection in the **Allowed hosts** column of the **Cloud roles** table, and replace the wildcard in the [**Edit connection** dialog](/docs/claude-tag/admins/federated-access/overview#manage-federated-connections-on-the-connectors-tab).
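
For AWS roles, the `aws:ResourceOrgID` option above could look like the permissions policy in this sketch. The organization ID and the choice of `s3:GetObject` are hypothetical; use your own ID and the actions Claude needs.

```python
import json


def org_scoped_policy(org_id: str, actions: list) -> dict:
    """Allow the actions only on resources owned inside one AWS organization."""
    return {
        "Version": "2012-10-17",
        "Statement": [{
            "Effect": "Allow",
            "Action": actions,
            "Resource": "*",
            # Without this condition, another account's resource policy
            # could open its resources to the role.
            "Condition": {"StringEquals": {"aws:ResourceOrgID": org_id}},
        }],
    }


# Hypothetical organization ID and action.
permissions = org_scoped_policy("o-exampleorgid", ["s3:GetObject"])
print(json.dumps(permissions, indent=2))
```

Naming your own resource ARNs in `Resource` instead of `*` narrows the role further.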

## Unsupported cloud requests and tools

When a cloud connection covers a request, [Agent Proxy](/docs/claude-tag/concepts/agent-identity#agent-proxy) replaces the request's `Authorization` header with the connection's credential. It also rewrites some paths. Both changes stop some requests and tools from working (current behavior, may change).

### AWS requests and tools

These limits apply on the hosts in an AWS connection's **Allowed hosts**:

* **Amazon ECR images**: Docker can't log in to an ECR registry, because Agent Proxy replaces the registry password with an AWS signature.
* **AWS CodeArtifact packages**: package managers such as npm and pip can't use CodeArtifact, because Agent Proxy replaces their CodeArtifact token with an AWS signature.

### Cloud Storage requests and tools

These limits apply on the hosts in a Google Cloud connection's **Allowed hosts**. If Claude doesn't need the connection for Cloud Storage, list only the other Google hosts that it needs in **Allowed hosts**, and [allow `storage.googleapis.com` without a credential](/docs/claude-tag/admins/add-connections#allow-a-host-without-a-credential). Claude can then download Go modules and signed URLs from that host.

* **`gsutil`**: requests fail with a `401` error. Have Claude use `gcloud storage` instead.
* **Objects in folders**: if the connection has **Path prefixes** for the Cloud Storage host, `gcloud storage` can't read objects in folders. Have Claude [use the XML API](#google-mcp-endpoints-and-the-credential-minting-block) for them.
* **Signed URLs**: Agent Proxy adds the connection's token to a request for a signed URL, and Google checks the identity's access instead of the URL's signature. Give the identity access to the object.
* **Go modules**: if the connection covers `storage.googleapis.com`, Go can fail to download large modules, because its default module proxy redirects to a signed URL on that host. Set `GOPROXY` to your own module mirror in the [environment variables for the channel](/docs/claude-tag/admins/customize#configure-the-environment-for-a-scope), and [allow the mirror's host](/docs/claude-tag/admins/add-connections#allow-a-host-without-a-credential). Use a mirror that doesn't redirect to Cloud Storage.

The limits on signed URLs and Go modules also apply to a [connector with a Google service account key](/docs/claude-tag/admins/connections/google#add-the-connector-with-a-service-account) if its **Allowed websites** cover Cloud Storage, as `*.googleapis.com` does. If Claude doesn't need that connector for Cloud Storage, list the Google API hosts that it does need instead.

### Object names that Agent Proxy changes

In S3 and Cloud Storage, avoid repeated slashes and `/./` segments in the names of objects that Claude works with. In a request's path, Agent Proxy changes both `reports//may.csv` and `reports/./may.csv` to `reports/may.csv`. The request can then read, overwrite, or delete `reports/may.csv` instead of the object that Claude named.
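
To find affected objects ahead of time, you can scan a list of names for these two patterns. This sketch reproduces only the two rewrites shown above and assumes nothing about other path changes. The function names are hypothetical.

```python
import re


# Hypothetical helpers; cover only "//" and "/./", as shown on this page.
def rewritten(name: str) -> str:
    """Collapse repeated slashes and "/./" segments into one slash."""
    return re.sub(r"/(?:\.?/)+", "/", name)


def risky_names(names: list) -> list:
    """Return the names that would point at a different object."""
    return [name for name in names if rewritten(name) != name]


names = ["reports//may.csv", "reports/./may.csv", "reports/may.csv"]
print(risky_names(names))  # ['reports//may.csv', 'reports/./may.csv']
```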

## Authorization servers

| Limit | Value |
| :- | :- |
| **Token endpoint** | A full HTTPS URL of at most 256 characters (current behavior, may change), with an optional path and no port, query, fragment, user name, password, spaces, or special characters. The same host rules as a gateway address apply, and a trailing slash is dropped. |
| Token audience | Your authorization server's issuer identifier as you entered it (an HTTPS URL on the same host as the token endpoint, with the same address rules), or the token endpoint URL exactly when you left the issuer identifier empty. It can't be changed after the server is connected. |
| **Resource** | Optional. An absolute URI with no fragment, at most 256 characters with no spaces (current behavior, may change). |
| **Scope** | Optional. Space-separated scope words with no quotes or backslashes, at most 256 characters in total (current behavior, may change). |
| **Allowed API hosts** | Can include the token endpoint's host only when the endpoint's address has a folder of its own, like `/oauth2` in `https://auth.example.com/oauth2/token`, and you list **Allowed API paths**. |
| **Allowed API paths** | Needed only when an allowed host covers the token endpoint's host. 1 to 32 paths, each starting with `/`, not ending with `/`, at most 256 characters, and not overlapping the token endpoint's folder. A path can't contain spaces, non-English letters, `..`, `//`, a part ending with a dot, or any of `%`, `?`, `#`, `;`, `@`, `+`, or a backslash (current behavior, may change). `*` matches only a literal `*`. |
| **Path prefixes** in the **Edit connection** dialog | Limits the connection to paths that start with one of these prefixes. A prefix can't allow a path outside **Allowed API paths** when those are listed, and `*` matches only a literal `*`. |
| Token exchange | A form-encoded `POST` that doesn't follow redirects and must complete within about 10 seconds (current behavior, may change). |
| Access token reuse | When `expires_in` is between 5 minutes and 1 day, the token is reused until about five minutes before it expires (for tokens shorter than 10 minutes, until half their lifetime has passed). When `expires_in` is missing or shorter than 5 minutes, the token is used for one request. When it is longer than a day, the token isn't cached either, so every request goes to the token endpoint. (Current behavior, may change.) |
| Subject check | Your authorization server performs it; the console has no connection check for token endpoints. The server must accept only your own agents' full subjects, or at minimum check that each token's subject starts with your organization's **Subject prefix**. |
| Endpoint reuse | A registered address can be connected as a gateway or as an authorization server, not both. An authorization server's audience address stays listed in the **Gateways** table after you remove the server, and frees its place among the 5 registered addresses only when you remove it there too. |
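
Two rows above can be sketched as small functions: how long an access token is reused for a given `expires_in`, and whether one entry in **Allowed API paths** follows the format rules. The function names are hypothetical. Exactly 5 minutes and exactly 1 day count as cacheable. The path check leaves out the rules on non-English letters and on overlap with the token endpoint's folder.

```python
from typing import Optional


# Hypothetical helper; the range from 300 to 86400 is inclusive.
def reuse_seconds(expires_in: Optional[int]) -> float:
    """Approximate reuse window in seconds; 0 means the token isn't cached."""
    if expires_in is None or expires_in < 300 or expires_in > 86400:
        return 0
    if expires_in < 600:
        return expires_in / 2  # half the lifetime for short tokens
    return expires_in - 300    # about five minutes before expiry


# Hypothetical helper; doesn't check non-English letters or folder overlap.
def api_path_ok(path: str) -> bool:
    if not path.startswith("/") or path.endswith("/") or len(path) > 256:
        return False
    if any(c in path for c in " %?#;@+\\"):
        return False
    if ".." in path or "//" in path:
        return False
    if any(part.endswith(".") for part in path.split("/")):
        return False
    return True


print(reuse_seconds(3600))  # 3300
print(reuse_seconds(400))   # 200.0
print(api_path_ok("/api/v1"))   # True
print(api_path_ok("/api/v1/"))  # False
```

Under these rules, raising `expires_in` past a day increases the load on the token endpoint instead of reducing it.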

## Testing

The console's connection check is the only way to have Anthropic send a token to your gateway before Claude does. There is no way to request a test token for your own use. To test end to end, follow the Verify step on each connection page.

## Related resources

* [Identity token reference](/docs/claude-tag/admins/federated-access/token-reference): claims, issuer, keys, and rotation
* [Connect a gateway](/docs/claude-tag/admins/federated-access/connect-a-gateway)
* [Connect an AWS role](/docs/claude-tag/admins/federated-access/aws)
* [Connect a Google Cloud identity](/docs/claude-tag/admins/federated-access/gcp)
* [Connect an authorization server](/docs/claude-tag/admins/federated-access/authorization-server)
* [Network requirements](/docs/claude-tag/admins/network-requirements): Anthropic's egress range and internet reachability