# Federated agent access
Source: https://claude.com/docs/claude-tag/admins/federated-access/overview

Claude Tag proves its identity to your systems with a short-lived signed token instead of a credential stored in Claude. Learn how the token works and which of the four connection types to use.

> [!NOTE]
> Federated connections are managed on the [**Federated agent access**](https://claude.ai/admin-settings/claude-tag/federated-cloud-access) page, under **Claude Tag** in the admin settings sidebar. Only an organization Owner, or an admin with full Claude Tag management permission, can connect a gateway, cloud role, or authorization server.

In Slack channels, Claude Tag acts under its own [agent identity](/docs/claude-tag/concepts/agent-identity) rather than as any person. Federated agent access lets that identity prove itself to your systems with a short-lived, signed identity token instead of a credential you store in Claude.

In the console, you connect your gateway, AWS role, Google Cloud identity, or authorization server under **Federated agent access**, add it to a [bundle](/docs/claude-tag/concepts/glossary#access-bundle), and [apply it to the channels](#manage-federated-connections-on-the-connectors-tab) where Claude should use it. Your cloud or gateway administrator configures that system to trust Anthropic's issuer and to check that each token's subject belongs to your organization. That system then decides what the agent may do. To confirm the connection works, ask Claude in one of those channels to make a small request, then check its reply and your system's logs.

Federated agent access works in one direction: Claude proves who it is to your systems. For the reverse direction, where your workloads prove who they are to the Claude API, see [Workload Identity Federation](https://platform.claude.com/docs/en/manage-claude/workload-identity-federation) on the Claude Developer Platform.

Your systems can accept the token in one of four ways. The table below says which to choose; the rest of the page explains what the token is and what to have ready.

## Choose a connection type

| Connection type | Who accepts the token | Choose it when |
| :- | :- | :- |
| **Gateway** | A service you run. It verifies the token, maps the agent to permissions, and forwards the request to your internal systems with credentials you hold. | You want one entry point in front of internal APIs. The [sample gateway](https://github.com/anthropics/claude-tag-wif-gateway-sample) is a starting point. |
| **AWS role** | AWS, through an IAM OIDC identity provider. AWS issues temporary credentials for a role whose trust policy names Anthropic's issuer and your organization. | Claude should call AWS APIs under a role you govern with IAM. |
| **Google Cloud identity** | Google Cloud, through a workload identity pool. Google issues an access token for the federated identity, acting as a service account if you name one. | Claude should call Google Cloud APIs under an identity you govern with IAM. |
| **Authorization server** | Your OAuth 2.0 authorization server. It accepts the token as a JWT bearer grant (RFC 7523) and returns an access token for your APIs. | Your APIs are already protected by your own OAuth server and you'd rather issue its tokens than run a gateway. |

In every case, the system on your side decides what the agent may do. Each connection type has its own setup page: [Connect a gateway](/docs/claude-tag/admins/federated-access/connect-a-gateway), [Connect an AWS role](/docs/claude-tag/admins/federated-access/aws), [Connect a Google Cloud identity](/docs/claude-tag/admins/federated-access/gcp), and [Connect an authorization server](/docs/claude-tag/admins/federated-access/authorization-server).
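
For the authorization server type, this minimal sketch shows how a token endpoint might read an RFC 7523 JWT bearer grant from a form-encoded request body. The `grant_type` value and the `assertion` parameter come from RFC 7523. The function name `read_jwt_bearer_grant` and the placeholder token are hypothetical, and the request Claude sends may carry other parameters.

```python
from urllib.parse import parse_qs

# Grant type URI defined by RFC 7523.
JWT_BEARER = "urn:ietf:params:oauth:grant-type:jwt-bearer"


def read_jwt_bearer_grant(form_body: str) -> str:
    """Hypothetical helper: return the unverified JWT from a token request."""
    params = parse_qs(form_body)
    # Simplification: a missing grant_type is reported the same as a wrong one.
    if params.get("grant_type") != [JWT_BEARER]:
        raise ValueError("unsupported_grant_type")
    assertions = params.get("assertion", [])
    # The grant carries exactly one JWT in the assertion parameter.
    if len(assertions) != 1:
        raise ValueError("invalid_request")
    return assertions[0]


# Placeholder token, not a real JWT.
body = (
    "grant_type=urn%3Aietf%3Aparams%3Aoauth%3Agrant-type%3Ajwt-bearer"
    "&assertion=header.payload.signature"
)
token = read_jwt_bearer_grant(body)
```

The returned string is still untrusted. The server has to verify it before issuing an access token.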

## How it works

1. When a request from Claude's sandbox needs one of your systems, [Agent Proxy](/docs/claude-tag/concepts/agent-identity#agent-proxy) matches it by destination to a federated connection that applies to the channel. If an allowed domain covers the same host, the request [can go out with no token](/docs/claude-tag/admins/federated-access/troubleshooting#requests-from-claude-arrive-with-no-token). Until an admin connects a system in **Federated agent access** and applies the connection to the channel, nothing matches and no token is issued for Claude's requests.
2. Anthropic issues an identity token. The token is a JSON Web Token (JWT) signed by Anthropic and valid for 10 minutes. Its subject names your organization and the agent, in the form `wimse://identity.anthropic.com/org/<your organization ID>/agent/<agent ID>`, and its audience names the destination. For a gateway, Claude reuses a token across a session's requests to that gateway for about five minutes, or until the gateway answers it with 401. A busy session can use many tokens at the same time. The other connection types use each token for one exchange.
3. Your side accepts the token. A gateway verifies it directly. AWS or Google Cloud exchanges it for a short-lived cloud credential. Your authorization server exchanges it for an access token. Agent Proxy attaches the result to Claude's request, or signs the request with it for AWS, and forwards the request.
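
The gateway reuse rule in step 2 can be modeled roughly as a cache that drops a token after about five minutes or on a 401. This is an illustration, not Agent Proxy's implementation: `GatewayTokenCache`, `issue_token`, and `clock` are hypothetical, the exact 300-second cutoff is an assumption, and the model keeps one token per session and gateway, whereas a busy session can hold many.

```python
from itertools import count

REUSE_SECONDS = 5 * 60  # assumption: "about five minutes" taken as 300 seconds


class GatewayTokenCache:
    """Hypothetical model of token reuse for one session and one gateway."""

    def __init__(self, issue_token, clock):
        self._issue = issue_token  # stand-in for Anthropic issuing a token
        self._clock = clock        # returns the current time in seconds
        self._entries = {}         # (session, gateway) -> (token, issued_at)

    def get(self, session, gateway):
        key = (session, gateway)
        now = self._clock()
        entry = self._entries.get(key)
        # Request a new token when none is cached or the reuse window has ended.
        if entry is None or now - entry[1] >= REUSE_SECONDS:
            entry = (self._issue(gateway), now)
            self._entries[key] = entry
        return entry[0]

    def on_response(self, session, gateway, status):
        # A 401 discards the cached token so the next request gets a new one.
        if status == 401:
            self._entries.pop((session, gateway), None)


now = [0]       # fake clock, in seconds
ids = count(1)  # numbers the placeholder tokens
cache = GatewayTokenCache(lambda gw: f"token-{next(ids)}", lambda: now[0])

first = cache.get("s1", "gw")         # token-1
now[0] = 120
reused = cache.get("s1", "gw")        # token-1, still inside the window
cache.on_response("s1", "gw", 401)
after_401 = cache.get("s1", "gw")     # token-2
now[0] = 420
after_window = cache.get("s1", "gw")  # token-3, 300 seconds after token-2
```

For a gateway operator, the practical consequence is that the same token can arrive on several requests, so a gateway shouldn't treat tokens as single-use or expect one token per session.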

Whichever system accepts the token must check five things:

* **Signature**, against the public keys Anthropic publishes, and **issuer**. Together these prove Anthropic issued the token.
* **Audience**. This proves the token was issued for the destination it's presented to: your gateway, your authorization server, your Google Cloud provider, or AWS.
* **Expiry**. This proves the token is fresh.
* **Subject**. This names your organization. Every Claude Tag organization's tokens come from the same issuer, and every organization's AWS tokens share the same audience, so the first four checks can pass for a token that belongs to another organization. Every connection type therefore requires a subject check. The strongest form accepts only the exact subjects of your own agents. The minimum form requires the subject to start with your **Subject prefix**, `wimse://identity.anthropic.com/org/<your organization ID>/agent/`, including the trailing `/agent/`. A gateway, an authorization server, or a Google Cloud attribute condition can pin `iss` and `tenant` instead, since `tenant` carries the same organization ID.
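
The checks above can be sketched as a function over the token's claims. This sketch assumes a JWT library has already verified the signature, and it reads the token's `iss`, `aud`, `exp`, and `sub` claims. The function names, audience, and IDs are hypothetical placeholders; copy the real values from the console.

```python
import time


def subject_prefix(org_id: str) -> str:
    # The trailing "/agent/" keeps org "abc" from matching org "abc2".
    return f"wimse://identity.anthropic.com/org/{org_id}/agent/"


def failed_checks(claims, issuer, audience, org_id, allowed_subjects=None, now=None):
    """Hypothetical helper: list the failed checks. Assumes a verified signature."""
    now = time.time() if now is None else now
    failed = []
    if claims.get("iss") != issuer:
        failed.append("issuer")
    # JWT allows "aud" to be a single string or a list of strings.
    aud = claims.get("aud")
    if audience not in (aud if isinstance(aud, list) else [aud]):
        failed.append("audience")
    if claims.get("exp", 0) + 60 <= now:  # allow up to 60 seconds of clock skew
        failed.append("expiry")
    sub = claims.get("sub", "")
    if allowed_subjects is not None:
        subject_ok = sub in allowed_subjects  # strongest form: exact subjects
    else:
        subject_ok = sub.startswith(subject_prefix(org_id))  # minimum form
    if not subject_ok:
        failed.append("subject")
    return failed


ISSUER = "https://identity.anthropic.com/agents"
AUDIENCE = "https://gateway.example"  # placeholder
ours = {"iss": ISSUER, "aud": [AUDIENCE], "exp": 1600,
        "sub": subject_prefix("abc") + "agent-1"}
theirs = {**ours, "sub": subject_prefix("abc2") + "agent-1"}

print(failed_checks(ours, ISSUER, AUDIENCE, "abc", now=1000))    # []
print(failed_checks(theirs, ISSUER, AUDIENCE, "abc", now=1000))  # ['subject']
```

The second token passes the issuer, audience, and expiry checks, and only the subject check rejects it.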

The console shows the issuer, the signing-key location, and your **Subject prefix** with copy buttons, and each setup page says where they go. The [identity token reference](/docs/claude-tag/admins/federated-access/token-reference) lists every value and claim and [compares the two forms of the subject check](/docs/claude-tag/admins/federated-access/token-reference#authorize-on-the-subject).
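
As one example of where the copied values might go, this sketch builds two candidate Google Cloud attribute conditions, which are CEL expressions over the token's `assertion` claims: one on the subject prefix and one that pins `iss` and `tenant`. The helper names, issuer, and organization ID are hypothetical placeholders, so check the result against the Google Cloud setup page before using it.

```python
def prefix_condition(subject_prefix: str) -> str:
    """Hypothetical helper: require the subject to start with the prefix."""
    return f"assertion.sub.startsWith('{subject_prefix}')"


def tenant_condition(issuer: str, org_id: str) -> str:
    """Hypothetical helper: pin the issuer and the tenant claim instead."""
    return f"assertion.iss == '{issuer}' && assertion.tenant == '{org_id}'"


ISSUER = "https://issuer.example"  # placeholder: copy the issuer from the console
ORG_ID = "abc"                     # placeholder organization ID
PREFIX = f"wimse://identity.anthropic.com/org/{ORG_ID}/agent/"

print(prefix_condition(PREFIX))
print(tenant_condition(ISSUER, ORG_ID))
```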

Anthropic stores no long-lived credential for your systems, and each call carries a short-lived signed token, so there is no key of yours to rotate or leak. Anthropic rotates its own signing keys, and the [token reference](/docs/claude-tag/admins/federated-access/token-reference#key-rotation) says how a verifier follows them.
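
A common way for a verifier to follow key rotation is to cache the published keys and refetch them when the cache is old or a token names an unknown key. The sketch below shows that general pattern. As the token reference describes, it selects the key by the token's `kid` header and refetches the keys on an unknown `kid` before rejecting the token; `KeyCache`, `fetch_keys`, and the one-hour maximum age are hypothetical.

```python
class KeyCache:
    """Hypothetical cache of signing keys, indexed by key ID (kid)."""

    def __init__(self, fetch_keys, clock, max_age=3600):
        self._fetch = fetch_keys  # stand-in for downloading the published keys
        self._clock = clock       # returns the current time in seconds
        self._max_age = max_age   # assumption: refresh at least once an hour
        self._keys = {}
        self._fetched_at = None

    def get(self, kid):
        now = self._clock()
        stale = self._fetched_at is None or now - self._fetched_at >= self._max_age
        # Refetch on an unknown kid (new key) or an old cache (retired keys).
        if stale or kid not in self._keys:
            self._keys = dict(self._fetch())
            self._fetched_at = now
        return self._keys.get(kid)  # None means reject the token


published = {"key-1": "public-key-A"}  # placeholder key set
keys = KeyCache(lambda: published, clock=lambda: 0)
before = keys.get("key-1")   # "public-key-A"

published.clear()            # simulate a rotation
published["key-2"] = "public-key-B"
after = keys.get("key-2")    # "public-key-B", found by refetching
retired = keys.get("key-1")  # None, no longer published
```

A production verifier would also rate-limit refetches, so tokens with made-up key IDs can't force a download on every request.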

To cut off access, remove the connection in the console. These lifetimes then apply:

| What | How long it lasts |
| :- | :- |
| A removed connection | Claude stops using a removed gateway at once, and a removed cloud role or authorization server within about a minute |
| An identity token already issued | 10 minutes from when it was issued |
| AWS credentials already exchanged | 1 hour, the role session length |
| A Google Cloud credential already exchanged | As long as Google Cloud issued it for |
| An access token from your authorization server | The `expires_in` your server returned |
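
The lifetimes above add up: a credential obtained just before Claude stops using the connection stays valid for its full lifetime. This rough estimate takes "about a minute" as 60 seconds and uses a hypothetical `expires_in` of 900 seconds; the helper name is also hypothetical.

```python
def access_window(stop_delay_s: int, credential_lifetime_s: int) -> int:
    """Hypothetical helper: seconds after removal until the last credential expires."""
    return stop_delay_s + credential_lifetime_s


STOP_DELAY = 60   # assumption: "about a minute" taken as 60 seconds
EXPIRES_IN = 900  # hypothetical value returned by your authorization server

windows = {
    # Claude stops at once, but an issued identity token is valid for 10 minutes.
    "gateway": access_window(0, 10 * 60),
    "aws_role": access_window(STOP_DELAY, 60 * 60),
    "authorization_server": access_window(STOP_DELAY, EXPIRES_IN),
}

for name, seconds in windows.items():
    print(name, seconds // 60, "minutes")
# gateway 10 minutes
# aws_role 61 minutes
# authorization_server 16 minutes
```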

Anthropic doesn't review your gateway, trust policy, or authorization server. When you connect a gateway, the console offers a connection check that confirms the gateway rejects a token whose subject names a different organization. The other connection types have no connection check. For an AWS role, **Check trust policy** in the role's row of the **Cloud roles** table compares a trust policy you paste with that connection's token format. That check runs in your browser and doesn't change the connection. Verify the rest yourself with the steps on each setup page.
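
To show the general shape of a policy you might paste into **Check trust policy**, this sketch builds a standard IAM OIDC trust policy with an audience condition and a subject-prefix condition. The account ID, provider, audience, organization ID, and helper name are hypothetical placeholders, and the conditions your connection's token format needs may differ, so follow the AWS setup page.

```python
import json


def trust_policy(account_id, provider, audience, org_id):
    """Hypothetical helper. provider is the issuer URL without "https://"."""
    prefix = f"wimse://identity.anthropic.com/org/{org_id}/agent/"
    return {
        "Version": "2012-10-17",
        "Statement": [{
            "Effect": "Allow",
            "Principal": {
                "Federated": f"arn:aws:iam::{account_id}:oidc-provider/{provider}"
            },
            "Action": "sts:AssumeRoleWithWebIdentity",
            "Condition": {
                "StringEquals": {f"{provider}:aud": audience},
                # The AWS audience is shared, so this condition names your organization.
                "StringLike": {f"{provider}:sub": prefix + "*"},
            },
        }],
    }


# All four arguments are placeholders.
policy = trust_policy("111122223333", "issuer.example", "example-audience", "abc")
print(json.dumps(policy, indent=2))
```

For the strongest form of the subject check, replace the `StringLike` condition with a `StringEquals` list of your agents' exact subjects.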

## Before you begin

* **Federated agent access** appears under **Claude Tag** in the console's left navigation. It doesn't appear for organizations whose compliance configuration excludes federated agent access.
* An organization Owner, or an admin with full Claude Tag management permission, makes the connection in the console.
* Your cloud or gateway administrator configures the system on your side: the gateway operator, your AWS or Google Cloud IAM administrator, or your authorization server's operator. Each setup page lists the values they configure.
* You know where Claude should use the connection: specific channels, specific workspaces, or all of Slack. A connection applies wherever its [bundle](/docs/claude-tag/concepts/glossary#access-bundle) applies, within the [limits for channels with guests and Slack Connect channels](/docs/claude-tag/admins/federated-access/limits#channels-with-guests-and-slack-connect-channels). A gateway can be added to more than one bundle; an AWS role or authorization server is connected in one bundle only.

Federated connections work in Slack channels, where Claude acts under your organization's agent identity. They don't work in one-to-one direct messages from members who have connected a Claude account, because those messages run under [the individual's own account](/docs/claude-tag/concepts/agent-identity#direct-message-channels).

## Manage federated connections on the Connectors tab

After you connect a system, choose where the connection applies. Each connect dialog puts the connection in the bundle you choose or create there.

The connection then also appears as a connector on the **Claude's connectors** tab under **Claude's access** at [`claude.ai/admin-settings/claude-tag`](https://claude.ai/admin-settings/claude-tag). Search the tab by name or host to find it. In the connector's **Access from** table, the **Credential** column of the connection's row shows its type. Manage it from there:

* **Choose where it applies**: a bundle you create in the connect dialog applies nowhere until you choose places. The bundle is listed on the **Bundles** tab, where you add places under **Where it applies** and click **Save changes**. To choose places from the connector's page instead, see [Give Claude access](/docs/claude-tag/admins/add-connections).
* **Edit its allowed hosts**: in the connector's **Access from** table, open the connection's **⋮** menu and choose **Edit** to open the **Edit connection** dialog.
* **Delete it from its bundle**: open the connection's bundle from the **Bundles** tab, and under **What's in it** choose **Remove credential** from the connection's **⋮** menu, then click **Delete** to confirm. The **Set by** column of the connector's **Access from** table names that bundle.

## Related resources

* [How agent identity works](/docs/claude-tag/concepts/agent-identity): the identity these tokens represent, and how Agent Proxy attaches credentials
* [Connect a gateway](/docs/claude-tag/admins/federated-access/connect-a-gateway): verify the token at a service you run
* [Connect an AWS role](/docs/claude-tag/admins/federated-access/aws): the IAM OIDC provider and trust policy
* [Connect a Google Cloud identity](/docs/claude-tag/admins/federated-access/gcp): the workload identity pool, provider, and attribute condition
* [Connect an authorization server](/docs/claude-tag/admins/federated-access/authorization-server): accept the token as a JWT bearer grant
* [Identity token reference](/docs/claude-tag/admins/federated-access/token-reference): every claim, the lifetime, and key rotation
* [Limits](/docs/claude-tag/admins/federated-access/limits): counts, lengths, lifetimes, and unsupported configurations
* [Troubleshoot federated agent access](/docs/claude-tag/admins/federated-access/troubleshooting): console messages, blocked requests, and rejections in your logs