# Identity token reference
Source: https://claude.com/docs/claude-tag/admins/federated-access/token-reference

The claims, issuer, signing keys, lifetime, and subject format of the identity token Claude Tag presents to a gateway, cloud provider, or authorization server.

When Claude calls a system you connected through Federated agent access, it proves who it is with a signed identity token instead of a stored credential. The token is a JSON Web Token (JWT) that names your organization and the agent making the request. A gateway you run receives it in the `Authorization: Bearer` header and verifies it directly. AWS, Google Cloud, or your authorization server receives it in a token exchange and returns one of its own credentials.

This page lists what the token contains so the engineer who configures the verifying side can pin the right values. For setup steps, see [Connect a gateway](/docs/claude-tag/admins/federated-access/connect-a-gateway), [Connect an AWS role](/docs/claude-tag/admins/federated-access/aws), [Connect a Google Cloud identity](/docs/claude-tag/admins/federated-access/gcp), or [Connect an authorization server](/docs/claude-tag/admins/federated-access/authorization-server).

The token is based on the [Workload Authorization Grant draft specification](https://datatracker.ietf.org/doc/draft-carleton-workload-authz-grant/). Where the draft and this page differ, configure your verifier from this page, and always [check the subject](#authorize-on-the-subject), because one issuer serves every Claude Tag organization.

## Issuer and signing keys

| Item | Value |
| :- | :- |
| Issuer (`iss`) | `https://identity.anthropic.com/agents`. Match it exactly, including the `/agents` path. |
| OpenID Connect (OIDC) discovery document | `https://identity.anthropic.com/agents/.well-known/openid-configuration` |
| Signing keys, as a JSON Web Key Set (JWKS) | `https://identity.anthropic.com/agents/jwks.json`, the `jwks_uri` named in the discovery document |
| Signing algorithm | ES256 only. Reject any other `alg`, including `none`. |
| Token type (`typ` header) | A gateway, AWS, and Google Cloud receive `JWT`. An authorization server receives `oauth-wag+jwt` or `JWT` depending on your organization, so accept both. |

Both documents are public and need no authentication to fetch. One issuer serves every Claude Tag organization, so the issuer and signature prove only that Anthropic issued the token. The [subject](#subject), or the `tenant` claim, is what ties a token to your organization.
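
The `alg` and `typ` rules in the table can be sketched as a header check that runs before signature verification. The `check_header` name and its `authorization_server` flag are hypothetical, and the exact-match comparison on `typ` is an assumption.

```python
import base64
import json


def check_header(token: str, *, authorization_server: bool = False) -> dict:
    """Hypothetical helper: return the JWT header, or raise ValueError."""
    segment = token.split(".")[0]
    # JWT segments are base64url without padding, so restore the padding first.
    header = json.loads(base64.urlsafe_b64decode(segment + "=" * (-len(segment) % 4)))
    if not isinstance(header, dict):
        raise ValueError("header is not a JSON object")
    # An allowlist of one algorithm also rejects "none".
    if header.get("alg") != "ES256":
        raise ValueError("unexpected alg")
    # Assumption: typ is compared exactly as the table spells it.
    allowed_typ = ("oauth-wag+jwt", "JWT") if authorization_server else ("JWT",)
    if header.get("typ") not in allowed_typ:
        raise ValueError("unexpected typ")
    return header
```

Passing this check proves nothing about who issued the token. It only filters out tokens that can't be valid before you look up a key.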

### Key rotation

Signing keys rotate, so don't pin a single key. If you run the verifier yourself, select the key by the token's `kid` header. When you see a `kid` you don't know, refetch the JWKS and look again before you reject the token. Most JWKS libraries do this by default. AWS and Google Cloud manage their own key caches.
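
A minimal sketch of that lookup, to show what a JWKS library does on an unknown `kid`. `KeyCache`, `fetch_jwks`, and the 5-second timeout are hypothetical; only the JWKS URL comes from this page.

```python
import json
import urllib.request

JWKS_URL = "https://identity.anthropic.com/agents/jwks.json"


def fetch_jwks() -> dict:
    """Hypothetical helper: download the public JWKS (timeout is an assumption)."""
    with urllib.request.urlopen(JWKS_URL, timeout=5) as response:
        return json.load(response)


class KeyCache:
    """Hypothetical cache that maps each kid to its JWK."""

    def __init__(self, fetch=fetch_jwks):
        self._fetch = fetch
        self._keys = {}

    def get(self, kid: str) -> dict:
        if kid not in self._keys:
            # Unknown kid: refetch and replace the whole set, which also
            # drops keys that are no longer published.
            self._keys = {key["kid"]: key for key in self._fetch()["keys"]}
        if kid not in self._keys:
            # Still unknown after a fresh fetch, so reject the token.
            raise LookupError("no signing key for this kid")
        return self._keys[kid]
```

This sketch refetches on every unknown `kid` and never on a timer. A production verifier would likely also rate-limit refetches and refresh the set periodically.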

## Lifetime

| Claim | Value |
| :- | :- |
| `iat` | When the token was issued, in seconds since the Unix epoch |
| `nbf` | 15 seconds before `iat` (current behavior, may change). Libraries check it automatically. |
| `exp` | 10 minutes (600 seconds) after `iat` |
| `jti` | A unique ID for this token |

Allow up to 60 seconds of clock skew when you check `exp`. Treat `exp` as the earliest moment a token may stop working, not as an exact cutoff, because cloud providers apply their own grace period.
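
As a sketch, the validity window works out as follows. `within_lifetime` is a hypothetical name.

```python
import time

CLOCK_SKEW_SECONDS = 60  # maximum allowance for exp


def within_lifetime(claims: dict, now=None) -> bool:
    """Hypothetical helper: True if now falls inside the token's window."""
    if now is None:
        now = time.time()
    earliest = claims["nbf"]
    latest = claims["exp"] + CLOCK_SKEW_SECONDS
    return earliest <= now < latest


iat = 1756600000
claims = {"iat": iat, "nbf": iat - 15, "exp": iat + 600}
print(within_lifetime(claims, now=iat + 659))  # True
print(within_lifetime(claims, now=iat + 660))  # False
```

With the full allowance, a verifier accepts a token until 600 + 60 = 660 seconds after `iat` by its own clock.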

Tokens can't be revoked before they expire, and there is no revocation list or introspection endpoint. When you remove a gateway in the console, Claude stops using it at once, but a token issued before the removal stays valid until it expires, at most 10 minutes later. When you remove a cloud role or authorization server, Claude stops using it within about a minute, but a credential from an earlier exchange stays valid with AWS, Google Cloud, or your server until it expires.

Claude reuses a token for a session's requests to the same gateway for about five minutes (half the token's lifetime) or until the gateway answers it with a 401. This is current behavior and may change. A busy session can also use many tokens at the same time. A gateway therefore sees new `jti` values often and the same `jti` on many requests, so don't treat a repeated `jti` as a replay. Google Cloud and an authorization server each see a token once per exchange.

## Subject

The `sub` claim names one agent in one organization:

```text
wimse://identity.anthropic.com/org/<your organization ID>/agent/<agent ID>
```

* The organization ID starts with `org_` and the agent ID with `cagt_`. Both use only letters, digits, `_`, and `-`, so neither can contain `/` or `:`.
* The **Connect a gateway**, **Connect an AWS role**, **Connect a Google Cloud identity**, and **Connect an authorization server** dialogs show your organization's **Subject prefix**, `wimse://identity.anthropic.com/org/<your organization ID>/agent/`. Every one of your agents' subjects starts with this prefix.
* An agent belongs to one Slack channel, except in cases such as a public channel shared with another workspace in your Enterprise Grid. Deleting and recreating a channel creates a new agent with a new ID.
* When a channel is shared with another workspace in your Enterprise Grid, or stops being shared, the agent ID in its tokens can change. If it does, a rule pinned to the old subject stops matching that channel's tokens, while a rule on your **Subject prefix** alone keeps matching.
* After a public channel is shared inside your Enterprise Grid, other sessions can use its agent ID, such as sessions in other public channels shared the same way. A rule pinned to that agent's subject accepts tokens from all of them.
* You can [find a channel's full subject](#find-the-subject-for-a-channel) on the channel's **Advanced** tab in the console.
* The console's connection check for a gateway presents a token for a reserved test agent in your organization, shown in the **Connect a gateway** dialog as the **Control subject**. Your gateway must answer that token with a 2xx status so the check can pass, and must grant that subject no access. See [Connect a gateway](/docs/claude-tag/admins/federated-access/connect-a-gateway).

The `wimse://` form follows the IETF WIMSE working group's workload identifier specification.
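
Because neither ID can contain `/` or `:`, a subject splits into its two parts without ambiguity. A minimal sketch, where `parse_subject` is a hypothetical name and "letters" is assumed to mean ASCII letters:

```python
import re

# Assumption: IDs use ASCII letters, digits, "_", and "-".
SUBJECT_PATTERN = re.compile(
    r"wimse://identity\.anthropic\.com"
    r"/org/(org_[A-Za-z0-9_-]+)"
    r"/agent/(cagt_[A-Za-z0-9_-]+)"
)


def parse_subject(sub: str) -> tuple:
    """Hypothetical helper: return (organization ID, agent ID)."""
    # fullmatch rejects anything before or after the expected form.
    match = SUBJECT_PATTERN.fullmatch(sub)
    if match is None:
        raise ValueError("not a well-formed agent subject")
    return match.group(1), match.group(2)


# Made-up IDs for illustration.
print(parse_subject("wimse://identity.anthropic.com/org/org_abc/agent/cagt_123"))
# ('org_abc', 'cagt_123')
```

Parsing confirms the shape only. You still need to compare the organization ID with your own.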

### Find the subject for a channel

An organization Owner, or an admin with full Claude Tag management permission, can copy the full subject that a channel's new sessions use. The agent ID is the part after `/agent/`.

1. Go to [**Claude's access > Channels**](https://claude.ai/admin-settings/claude-tag?access=channels) and open the channel's page. A channel has no page or agent ID until Claude joins it or you [set it up first](/docs/claude-tag/admins/attach-to-scope#set-up-a-channel-before-claude-joins).
2. On the **Advanced** tab, under **Identifiers**, copy **Subject for federated access**.

Some channels, such as a private channel shared across workspaces in your Enterprise Grid, have no subject until their first session. If the page says that the channel has no subject yet, mention `@Claude` in the channel, then reload the page.

> [!WARNING]
>
> Some subjects belong to an agent that several channels share. A rule pinned to one of them also accepts tokens from the other channels. If the page says "Roles that trust this sub value are open to other channels too", the channel's subject is one of them. A subject you read from tokens or logs can be one too, with no such message.

The console doesn't show a subject in cases such as a Slack Connect channel, a group DM, or a direct message from a member without a Claude account. An older thread can also use a different subject from the one shown. For those, read the subject from the tokens you receive or from your cloud provider's logs, and check that it starts with your **Subject prefix** before you add it to a rule.

A code channel (a Slack channel dedicated to one piece of work) can use a different subject from the channel it was started in. Look for its subject on the code channel's own page, or in your logs.

### Authorize on the subject

A token with a valid signature, issuer, audience, and expiry can still belong to another organization, because one issuer serves every Claude Tag organization and every organization's AWS tokens share one audience. Only the subject, or the `tenant` claim, says which organization a token belongs to, so every verifier, trust policy, and attribute condition must check it. Write the check in one of two forms, strongest first:

* **Pin the exact subjects.** Accept only the full subjects of your own agents. This is the strongest form, so use it whenever your use case allows. Before you add a subject you learned from a token or a log, check that it starts with your **Subject prefix**. Update the rule whenever an agent ID changes: always when a Slack channel is deleted and recreated, and sometimes when a channel is [shared with another workspace in your Enterprise Grid](#subject) or stops being shared. A gateway's list must also include the **Control subject**.
* **Require your organization.** If keeping a list of exact subjects isn't practical, require that `sub` start with your **Subject prefix**, including the `/agent/`, or pin `iss` together with `tenant`, which carries the same organization ID. This is the minimum, and it accepts every agent in your organization, including agents in channels created later.
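
The two forms can be sketched for a gateway as one decision function that runs on an already verified token. The IDs are the made-up values from the example payload, and `decide`, its return values, and the **Control subject** placeholder are hypothetical.

```python
SUBJECT_PREFIX = (
    "wimse://identity.anthropic.com/org/org_01Hx7rQkPzT9sN3mVbJw2eYd/agent/"
)
# Hypothetical placeholder: copy the real value from the Connect a gateway dialog.
CONTROL_SUBJECT = SUBJECT_PREFIX + "cagt_control_placeholder"
PINNED_SUBJECTS = {SUBJECT_PREFIX + "cagt_01Mz4kVnXr8TqWb2pLsJ7hYe"}


def decide(sub: str, pinned=None) -> str:
    """Hypothetical helper: return "allow", "control", or "deny"."""
    # Handle the test agent first: answer 2xx, but grant no access.
    if sub == CONTROL_SUBJECT:
        return "control"
    if pinned is not None:
        allowed = sub in pinned  # strongest form: exact subjects only
    else:
        allowed = sub.startswith(SUBJECT_PREFIX)  # minimum: any agent in the org
    return "allow" if allowed else "deny"


new_agent = SUBJECT_PREFIX + "cagt_new"
print(decide(new_agent, PINNED_SUBJECTS))  # deny
print(decide(new_agent))  # allow
```

The trailing `/agent/` matters: without it, a prefix ending in `org_abc` would also match a subject from `org_abcd`. Checking the control subject first keeps the organization-wide rule from granting it access.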

## Audience

The `aud` claim is a JSON array with one element. Use your library's audience option rather than comparing the raw claim text; some libraries print a one-element array as a bare string.

| Where the token goes | `aud` |
| :- | :- |
| A gateway you connected | The HTTPS address you registered, for example `https://gateway.example.com`. The console accepts only a bare host on the standard port and stores it in lowercase. |
| AWS | `sts.amazonaws.com` |
| Google Cloud | Your workload identity provider's full resource name, for example `//iam.googleapis.com/projects/123456789/locations/global/workloadIdentityPools/claude/providers/agents` |
| An authorization server | Your server's issuer identifier as you entered it when connecting the server (an HTTPS URL on the token endpoint's host), for example `https://auth.example.com`. If you left the issuer identifier empty, the token endpoint URL exactly as registered, for example `https://auth.example.com/oauth2/token`. |

The audience identifies the destination, not your organization; every organization's AWS tokens share `sts.amazonaws.com`. Always check the [subject](#subject) too.
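
This sketch shows roughly what a library's audience option does, and why comparing raw text is risky. `audience_matches` is a hypothetical name, and the lookalike host is made up.

```python
def audience_matches(claims: dict, expected: str) -> bool:
    """Hypothetical helper: True if expected is one of the aud values."""
    aud = claims.get("aud")
    # Accept both the array form and a bare string.
    values = [aud] if isinstance(aud, str) else aud
    # Membership in a list compares whole values, never substrings.
    return isinstance(values, list) and expected in values


expected = "https://gateway.example.com"
lookalike = "https://gateway.example.com.attacker.test"  # made-up host
print(audience_matches({"aud": [expected]}, expected))  # True
print(audience_matches({"aud": lookalike}, expected))  # False
print(expected in lookalike)  # True: a substring test would wrongly accept it
```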

## Claims

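A token carries the following claims. The `platform`, `slack_workspace_id`, and `slack_channel_id` claims appear only in the cases their rows describe.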

| Claim | Value |
| :- | :- |
| `iss` | `https://identity.anthropic.com/agents` |
| `sub` | The agent's subject; see [Subject](#subject) |
| `aud` | One-element array; see [Audience](#audience) |
| `iat`, `nbf`, `exp` | Issued-at, not-before, and expiry times; see [Lifetime](#lifetime) |
| `jti` | Unique token ID |
| `tenant` | Your Claude organization ID, the same value as the subject's `org/` segment. Together with `iss`, this is the pair a relying party pins to trust tokens from one organization. Not your cloud or identity provider's tenant ID. |
| `agent_id` | The agent ID, the same value as the subject's `agent/` segment |
| `profile_id` | The ID of the bundle the connection belongs to, starting with `capp_`. Informational. |
| `platform` | `slack`. Present whenever `slack_workspace_id` is. |
| `slack_workspace_id` | The ID of the Slack workspace Claude is acting in. Present when the request came from a Slack workspace your organization owns, except in cases such as a channel shared with another workspace in your Enterprise Grid. |
| `slack_channel_id` | The ID of the Slack channel Claude is acting in. Present whenever `slack_workspace_id` is and Claude is acting in one channel rather than a whole workspace. |

Tokens may carry additional claims Anthropic uses internally for audit; ignore any claim not listed here and never base an authorization decision on it.

Three claim names are reserved and absent from every token: `platform_user_id`, `actor_sub`, and `account_id`. Don't write a rule that depends on them. An absent claim is omitted from the token, never sent empty.

Anthropic sends the token only to the destinations you connect in **Federated agent access**. When the request comes from Slack, the `slack_workspace_id` and `slack_channel_id` claims can carry your Slack workspace and channel IDs to that destination along with your organization and agent IDs.

Authorize on `sub`, as described under [Authorize on the subject](#authorize-on-the-subject). A gateway or authorization server, which can read every claim, can use `tenant` and `agent_id` instead, because they repeat the subject's two parts. An AWS trust policy matches on `sub` and `aud` only; a Google Cloud attribute condition can read `sub` or `tenant`. The token carries no claim that names the person behind the request, and no `groups`, `roles`, or `scope` claims. A rule that needs `slack_workspace_id` or `slack_channel_id` should refuse a token that lacks them.
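
A minimal sketch of a rule that needs the Slack claims, assuming the token's signature, issuer, audience, and expiry are already verified. `channel_allowed` is a hypothetical name, and the IDs are the made-up values from the example payload.

```python
TENANT = "org_01Hx7rQkPzT9sN3mVbJw2eYd"
WORKSPACE_ID = "T01HX7RQKPZT"
ALLOWED_CHANNEL_IDS = {"C01MZ4KVNXRT"}


def channel_allowed(claims: dict) -> bool:
    """Hypothetical rule. Assumes claims come from a verified token."""
    # Tie the token to your organization before looking at anything else.
    if claims.get("tenant") != TENANT:
        return False
    workspace = claims.get("slack_workspace_id")
    channel = claims.get("slack_channel_id")
    # Absent claims are omitted, so refuse a token that lacks either one.
    if workspace is None or channel is None:
        return False
    return workspace == WORKSPACE_ID and channel in ALLOWED_CHANNEL_IDS
```

This rule fails closed, so it also refuses requests from a channel whose tokens omit the Slack claims, such as one shared with another workspace in your Enterprise Grid.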

> [!NOTE]
>
> Anthropic may add claims to the token. A verifier must ignore claims it doesn't recognize and must never require a claim that isn't listed here.

### Example payload

This is the decoded payload of a token sent to a gateway registered as `https://gateway.example.com`, for a request from a Slack channel. The IDs are made up, and opaque claims are left out.

```json
{
  "iss": "https://identity.anthropic.com/agents",
  "sub": "wimse://identity.anthropic.com/org/org_01Hx7rQkPzT9sN3mVbJw2eYd/agent/cagt_01Mz4kVnXr8TqWb2pLsJ7hYe",
  "aud": ["https://gateway.example.com"],
  "iat": 1756600000,
  "nbf": 1756599985,
  "exp": 1756600600,
  "jti": "MX4KT2R7WBH5QZ3NDJ6PVA25FC",
  "tenant": "org_01Hx7rQkPzT9sN3mVbJw2eYd",
  "agent_id": "cagt_01Mz4kVnXr8TqWb2pLsJ7hYe",
  "profile_id": "capp_01Qw9tHnKj5Rz3mXb7PvL2cY",
  "platform": "slack",
  "slack_workspace_id": "T01HX7RQKPZT",
  "slack_channel_id": "C01MZ4KVNXRT"
}
```

## Verify a token

Use a maintained JWT or OIDC library for your language, and confirm that your verifier performs all five checks. Most libraries check issuer and audience only when you configure them to.

1. **Signature**: verified against a key from the JWKS, ES256 only.
2. **Issuer**: exactly `https://identity.anthropic.com/agents`.
3. **Audience**: the value registered for your gateway, cloud provider, or authorization server.
4. **Expiry**: `exp` is in the future, allowing up to 60 seconds of clock skew.
5. **Subject**: `sub` is one of your own agents' full subjects, or at minimum starts with your organization's **Subject prefix** (or `tenant` is your organization ID). Libraries don't do this one for you.

Reject the token if any check fails, and answer with a generic 401 that doesn't echo the token.
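
A minimal sketch of all five checks for a gateway, assuming a current PyJWT 2.x release installed with its `crypto` extra. The choice of PyJWT, the function names, and the audience and organization values (taken from the made-up example payload) are assumptions.

```python
from functools import lru_cache

ISSUER = "https://identity.anthropic.com/agents"
JWKS_URL = ISSUER + "/jwks.json"
# Assumption: replace these two with your own registered values.
AUDIENCE = "https://gateway.example.com"
SUBJECT_PREFIX = (
    "wimse://identity.anthropic.com/org/org_01Hx7rQkPzT9sN3mVbJw2eYd/agent/"
)


def subject_ok(sub) -> bool:
    """Check 5, minimum form: the subject belongs to your organization."""
    return isinstance(sub, str) and sub.startswith(SUBJECT_PREFIX)


@lru_cache(maxsize=1)
def jwks_client():
    """Share one client so its JWKS cache is reused across requests."""
    import jwt  # PyJWT, imported lazily so subject_ok works without it

    return jwt.PyJWKClient(JWKS_URL)


def verify(token: str):
    """Hypothetical helper: return the claims, or None (answer a generic 401)."""
    import jwt

    try:
        signing_key = jwks_client().get_signing_key_from_jwt(token)  # by kid
        claims = jwt.decode(
            token,
            signing_key.key,
            algorithms=["ES256"],  # check 1
            issuer=ISSUER,  # check 2
            audience=AUDIENCE,  # check 3
            leeway=60,  # check 4; PyJWT applies it to nbf and iat as well
            options={"require": ["exp", "iss", "aud", "sub"]},
        )
    except jwt.PyJWTError:
        return None
    return claims if subject_ok(claims["sub"]) else None
```

Returning `None` for every failure keeps the reason out of the response. To pin exact subjects, replace `subject_ok` with a membership test against your list, and handle the **Control subject** separately so it gets no access.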

To read a captured token's claims while debugging, decode its middle segment. JWT payloads are base64url-encoded without padding, so a plain `base64 -d` often fails:

```bash
# Print the payload of the token in $TOKEN without verifying it
python3 -c 'import base64,json,sys; p=sys.argv[1].split(".")[1]; print(json.dumps(json.loads(base64.urlsafe_b64decode(p + "=" * (-len(p) % 4))), indent=2))' "$TOKEN"
```

Decoding doesn't verify anything. Log the subject and your decision, never the token itself.
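
One way to keep tokens out of logs is a logging helper that never receives the token. In this sketch, `log_decision`, the logger name, and the log format are all hypothetical.

```python
import logging

logger = logging.getLogger("gateway.auth")  # hypothetical logger name


def log_decision(verified_claims, allowed: bool) -> str:
    """Hypothetical helper: log and return one line with subject and decision."""
    # Pass None when verification failed: an unverified sub can say anything.
    sub = verified_claims["sub"] if verified_claims else "unverified"
    line = "sub=%s decision=%s" % (sub, "allow" if allowed else "deny")
    logger.info(line)
    return line


print(log_decision(None, False))  # sub=unverified decision=deny
```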

## Related resources

* [Connect a gateway](/docs/claude-tag/admins/federated-access/connect-a-gateway): verify the token yourself at a service you run
* [Connect an AWS role](/docs/claude-tag/admins/federated-access/aws): the trust policy that pins these values
* [Connect a Google Cloud identity](/docs/claude-tag/admins/federated-access/gcp): the attribute condition that pins these values
* [Connect an authorization server](/docs/claude-tag/admins/federated-access/authorization-server): accept the token as a JWT bearer grant
* [Limits](/docs/claude-tag/admins/federated-access/limits): lengths, counts, and lifetimes in one place
* [Sample gateway](https://github.com/anthropics/claude-tag-wif-gateway-sample): a Python gateway that verifies the token and pins subjects exactly or by organization, with offline tests