# Troubleshoot federated agent access
Source: https://claude.com/docs/claude-tag/admins/federated-access/troubleshooting

Errors from Claude Tag's federated agent access and what fixes each: console dialog messages, requests Claude reports as blocked or failed, and rejections your gateway, AWS, Google Cloud, or authorization server records.

> [!NOTE]
>
> Federated connections are managed on the [**Federated agent access**](https://claude.ai/admin-settings/claude-tag/federated-cloud-access) page, under **Claude Tag** in the admin settings sidebar. Changing them needs an organization Owner, or an admin with full Claude Tag management permission.

This page covers what goes wrong after you connect a gateway, AWS role, Google Cloud identity, or authorization server through **Federated agent access**. It's organized by where the problem shows up: a message in a console dialog, an error Claude reports in the thread, or a rejection in your own logs. The [identity token reference](/docs/claude-tag/admins/federated-access/token-reference) explains the token terms used below.

First confirm two things that have nothing to do with federation:

* The connection applies to the channel, as [Manage federated connections on the Connectors tab](/docs/claude-tag/admins/federated-access/overview#manage-federated-connections-on-the-connectors-tab) describes. For a gateway, the scope's custom instructions also [name the gateway's address](/docs/claude-tag/admins/federated-access/connect-a-gateway#let-agents-reach-the-gateway), so Claude knows the gateway exists.
* You tested in a new thread. A thread already running isn't told about a connection added after it started; ask Claude for the service by name, or send [`@Claude !restart`](/docs/claude-tag/users/commands#restart-a-stuck-or-wrong-context-session) in that thread.

If Claude reports that a host isn't allowed before any request is sent, see [Claude says a host isn't allowed](/docs/claude-tag/admins/troubleshooting#claude-says-a-host-isn%E2%80%99t-allowed-or-it-can%E2%80%99t-reach-the-internet).

## Messages in the console

Most dialog messages say what to do. The table adds what each message leaves out. The one message that needs more, "The check didn't pass", has its own entry below the table, followed by an entry on what removing and reconnecting a gateway does.

| Message | What it means | Do this |
| :- | :- | :- |
| "The check can't run right now. Try again later, or skip the check and record why." | Anthropic couldn't produce the test tokens for the connection check. The problem is on Anthropic's side, not your gateway's. | Wait a few minutes and click **Run check and connect** again. If the message persists, select the **Skip the check** option, enter a **Reason for skipping**, and click **Connect without the check**; remove and reconnect the gateway later to record a passed check. |
| "Too many checks in a short time." followed by how long to wait | Your organization ran the connection check too many times in quick succession. The limit counts every admin in the organization. Entering an address that is already registered runs the check again and counts too, unless the **Skip the check** option is selected. | Wait the time the message names. To add an existing gateway to a bundle, click **Add to bundle** (**Add to another bundle** on a row already in one) in the **Gateways** table instead of entering its address again. |
| "Too many attempts in a short time." in the **Connect an authorization server** dialog | A general request limit, not the connection check; registering a token endpoint never runs the check. | Wait the time the message names and try again. |
| "Connecting a gateway needs full Claude Tag management permission. Ask an organization owner." or "This needs full Claude Tag management permission. Ask an organization owner." | Your account can't change federated connections. Channel managers, and admins whose Claude Tag permission covers specific channels only, can't connect a gateway, cloud role, or authorization server. | Ask an organization Owner, or an admin with full Claude Tag management permission, to make the connection from their own account. |
| A dialog message containing "isn't enabled for your organization yet", or **Federated agent access** is missing under **Claude Tag** in the left navigation | Federated agent access isn't available to organizations whose compliance configuration excludes it. The navigation item is also hidden from channel managers and from admins whose Claude Tag permission covers specific channels only, because connecting a system needs full Claude Tag management permission. | Ask an organization Owner, or an admin with full Claude Tag management permission, to open the page. If it's missing for them too, your organization's compliance configuration excludes the feature. |
| "This organization has reached its limit of 5 gateways. Remove one to connect another." or, in the **Connect an authorization server** dialog, "…limit of 5 registered gateways, which includes token endpoints." | An organization can register 5 addresses. An authorization server's audience address (its **Issuer URL** value, or its token endpoint when that field is empty) is also registered as a gateway, so it counts toward the same 5 and appears in the **Gateways** table marked "Used by a connected authorization server. Manage it from the Authorization servers section." An address is either a gateway or a token endpoint in your organization, not both. | In the **Gateways** table, click **Remove** in the row of a gateway you no longer use. To free an authorization server's row, click **Remove** in the server's row of the **Authorization servers** table first, then remove its address from the **Gateways** table. See [Removing and reconnecting a gateway](#removing-and-reconnecting-a-gateway). |
| "This gateway is already registered. Close this dialog and pick it from the list to add it to a bundle." | The address is already registered in your organization, and the dialog couldn't load its row to continue. This message is rare: entering a registered address normally runs the connection check again without changing the stored result, then moves on to the bundle step. | Click **Cancel**, then click **Add to bundle** (**Add to another bundle** on a row already in one) in the gateway's row of the **Gateways** table. |
| "This role is already connected in the bundle `<bundle>`." or "This token endpoint is already connected in the bundle `<bundle>`." | An AWS role or token endpoint can be connected in only one bundle, and this one already is. | To use the connection in more channels, apply that bundle in more places instead. To move a role, delete the connection from its bundle, as [Manage federated connections on the Connectors tab](/docs/claude-tag/admins/federated-access/overview#manage-federated-connections-on-the-connectors-tab) describes. Then connect it again from its own dialog and pick the new bundle. To move a token endpoint, follow [Change the allowed API paths or scope](/docs/claude-tag/admins/federated-access/authorization-server#change-the-allowed-api-paths-or-scope) and choose the new bundle. |
| "`<name>` already covers `<host>` in this bundle, so Claude would never use this connection for the hosts they share. Change the hosts or choose another bundle." in the **Connect a Google Cloud identity** dialog | Another Google Cloud connection in the bundle you chose already has that host under **Allowed hosts**, whatever its provider or service account. Claude uses the first connection in a bundle whose hosts match a request, so the new connection would never be used for the shared host. A wildcard such as `*.googleapis.com` covers every subdomain but not `googleapis.com` itself. The dialog won't connect until the overlap is gone. | Remove the shared host from the new connection's **Allowed Google hosts**, or choose another bundle. To give the host to the new connection instead, first narrow the existing one's **Allowed hosts** in its **Edit connection** dialog, as [Manage federated connections on the Connectors tab](/docs/claude-tag/admins/federated-access/overview#manage-federated-connections-on-the-connectors-tab) describes. |
| "Couldn't connect the gateway. Try again.", "Couldn't add the gateway to the bundle.", "Couldn't connect the role. Try again.", "Couldn't connect the identity. Try again.", "Couldn't register the authorization server. Try again.", or "Couldn't connect the authorization server. Try again." | The request failed for a reason the dialog doesn't name, most often a temporary one. | Try once more. If the message persists, contact your Anthropic account team with the details under [Contact Anthropic](#contact-anthropic). |
| "The issuer URL must be an https URL on the same host as the token endpoint. Leave it empty to use the token endpoint as the audience." in the **Connect an authorization server** dialog | The **Issuer URL** value must be an HTTPS URL on the same host as the token endpoint, or empty. The token is only ever presented to that server, so its audience must name that server. | Enter the issuer identifier your authorization server uses, on the token endpoint's host, or clear the field to use the token endpoint as the audience. |
| "This token endpoint is already connected. Manage it from the Authorization servers section." in the **Connect an authorization server** dialog | An authorization server with this token endpoint is already connected in one of your organization's bundles, and a server can be connected only once. The dialog checks this before it registers anything. | To use the server in more channels, apply its bundle in more places. To connect it again, follow [Change the allowed API paths or scope](/docs/claude-tag/admins/federated-access/authorization-server#change-the-allowed-api-paths-or-scope). |
| "That address is already connected as a gateway. Enter your authorization server's own addresses, or remove the gateway first." in the **Connect an authorization server** dialog | The token endpoint, or the **Issuer URL** value, is the address of a gateway connected in one of your organization's bundles. One address can't be both, because a token sent to the gateway could be replayed to the server as a grant. | Enter the token endpoint and issuer identifier your authorization server publishes. To use that address for the server instead, remove the gateway first: delete the gateway's connection from its bundle, as [Manage federated connections on the Connectors tab](/docs/claude-tag/admins/federated-access/overview#manage-federated-connections-on-the-connectors-tab) describes. Then, in the **Gateways** table under **Federated agent access**, click **Remove** in the gateway's row. |
| "That address is registered by a connected authorization server. Enter your gateway's address, or remove the server first." in the **Connect a gateway** dialog | The address you entered is a connected authorization server's token endpoint or audience, for example a server whose **Issuer URL** is the bare host `https://auth.example.com`. One address can't be both, because a token sent to the gateway could be replayed to that server as a grant. | Enter the host your gateway answers on. To use that address for a gateway instead, remove the server first: in the **Authorization servers** table, click **Remove** in the server's row. |
| "That address is already a connected authorization server's audience. Enter this server's own issuer URL." in the **Connect an authorization server** dialog | The **Issuer URL** value (or the token endpoint, when **Issuer URL** is empty) is already another connected authorization server's audience or token endpoint. Two servers can't share an audience, because a token minted for one would be valid at the other. | In the **Issuer URL** field, enter the issuer identifier this server publishes. If the other server holds this identifier by mistake, [remove that server and connect it again](/docs/claude-tag/admins/federated-access/authorization-server#change-the-allowed-api-paths-or-scope), entering its own issuer URL instead of its old audience. |
| "The address is too long. Issuer URLs have at most 256 characters." under the **Issuer URL** field of the **Connect an authorization server** dialog | The **Issuer URL** field accepts at most 256 characters, the same limit as the **Token endpoint** field. | Check that the field holds only the issuer identifier, for example `https://auth.example.com`, and not a longer value pasted by mistake. |
| "Couldn't check the addresses against your gateways and servers. Close this dialog and try again." in the **Connect an authorization server** dialog, or "Couldn't check the address against your authorization servers. Close this dialog and try again." in the **Connect a gateway** dialog | Before it registers an address, each dialog loads your organization's existing connections to check that the address doesn't clash with a connected gateway or authorization server. That list didn't load, and the dialog doesn't register an address it couldn't check. | Close the dialog and open it again. If the message persists, reload the page, then contact your Anthropic account team with the details under [Contact Anthropic](#contact-anthropic). |
| An address-field message such as "Enter only the host, like `https://gateway.example.com`, with no path, port or trailing slash.", "Enter a host name, not an IP address.", "That is an Anthropic address. Enter your own gateway's host name.", "That host name only works inside a private network. Enter a host name that is reachable from the internet.", or "That host is reserved for cloud token exchange. Enter your own gateway's host name." | A gateway address is an HTTPS host only, with a domain name of at least two labels. A token endpoint may have a path, but no port, query, fragment, or sign-in details. Neither can be an IP address, a private-network name, an Anthropic-owned host, or a host cloud providers use for token exchange. | Enter the public address the service answers on, for example `https://gateway.example.com` or `https://auth.example.com/oauth2/token`. The console can't register a private address even with the check skipped. |
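
To check an address before you enter it, you can apply the address and **Issuer URL** rules from the table yourself. This is a minimal sketch, not the console's validator: the function names and problem strings are hypothetical, and it skips the private-network, Anthropic-owned, and reserved-host rules because this page doesn't list those hosts.

```python
import ipaddress
from urllib.parse import urlsplit

MAX_LENGTH = 256  # Limit for the Issuer URL and Token endpoint fields.


def address_problems(address: str, token_endpoint: bool) -> list[str]:
    """Hypothetical helper: list shape problems in a gateway or endpoint address."""
    parts = urlsplit(address)
    host = parts.hostname or ""
    problems = []
    if parts.scheme != "https":
        problems.append("not HTTPS")
    if "@" in parts.netloc:
        problems.append("has sign-in details")
    # Drop sign-in details and any bracketed IPv6 literal, then look for ":port".
    if ":" in parts.netloc.rpartition("@")[2].rpartition("]")[2]:
        problems.append("has a port")
    if "?" in address or "#" in address:
        problems.append("has a query or fragment")
    if parts.path and not token_endpoint:
        problems.append("has a path or trailing slash")
    if token_endpoint and len(address) > MAX_LENGTH:
        problems.append("too long")
    try:
        ipaddress.ip_address(host)
        problems.append("is an IP address")
    except ValueError:
        if "." not in host.strip("."):
            problems.append("fewer than two labels")
    return problems


def issuer_problems(issuer: str, token_endpoint: str) -> list[str]:
    """Hypothetical helper: an empty issuer is valid, the endpoint is the audience."""
    if not issuer:
        return []
    parts = urlsplit(issuer)
    problems = []
    if parts.scheme != "https":
        problems.append("not HTTPS")
    if parts.hostname != urlsplit(token_endpoint).hostname:
        problems.append("not on the token endpoint's host")
    if len(issuer) > MAX_LENGTH:
        problems.append("too long")
    return problems


print(address_problems("https://gateway.example.com/", token_endpoint=False))
# ['has a path or trailing slash']
print(address_problems("https://auth.example.com/oauth2/token", token_endpoint=True))
# []
```

An empty list means only that the shape looks right; the console can still refuse the host itself.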

### The check didn't pass

**What you see**

The **Connect a gateway** dialog shows "The check didn't pass. Claude couldn't reach the gateway, or the gateway didn't reject a token whose subject isn't your organization while accepting one that is. Fix the gateway and run the check again. Skip the check only if the gateway can't be reached from the internet yet or can't accept the test token yet. If the gateway might accept tokens for a subject outside your organization, fix it before you connect it."

**What it means**

The connection check sent two requests to your gateway and didn't get the two answers it needs. The gateway must reject a token whose subject isn't your organization, and it must accept a token for your **Control subject**. The console shows this one message for every failed check, so it doesn't say which request failed. If this was a new address, nothing was registered.

**How to resolve**

The check sends an empty `POST` to the address itself, with nothing added after the host. It does this twice, once with each test token. Work through the causes in order.

| Check | What to do |
| :- | :- |
| Claude can reach the address from the internet over HTTPS | Confirm the host resolves publicly, the TLS certificate is valid, and the gateway isn't behind a VPN. |
| An empty `POST` to the address itself is answered directly | The check doesn't follow redirects, and any status other than the two expected ones fails it, including a 503 from a gateway that couldn't fetch the signing keys. |
| The token whose subject isn't your organization gets 401 or 403 | If the gateway answered 2xx, the subject check is missing or wrong. |
| The token for the **Control subject** gets 2xx | A gateway that rejects every token is usually missing the control subject, or has a wrong issuer, audience, or key setting. With the sample gateway, add the **Control subject** as a `principals` entry with `allowed_services: []` in `config.yaml`. |

A 503 from the gateway usually means it can't reach `https://identity.anthropic.com` to fetch the keys. For a gateway that rejects every token, [Your gateway rejects every token](#your-gateway-rejects-every-token) lists each setting to compare. If you deployed [Anthropic's sample gateway](https://github.com/anthropics/claude-tag-wif-gateway-sample), its `config.yaml` must carry your real organization ID in the control-subject entry.
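
Because the console doesn't say which request failed, it can help to narrow it down yourself. This sketch assumes your gateway's access log shows the status it returned for each of the two requests; both function names are hypothetical. The probe sends no token, so it tests only reachability, TLS, and redirects.

```python
import http.client


def empty_post_status(host: str) -> int:
    """Hypothetical probe: send an empty POST to the bare host, with no token.

    http.client verifies the TLS certificate and never follows redirects,
    so a 3xx answer is returned as is.
    """
    conn = http.client.HTTPSConnection(host, timeout=10)
    try:
        conn.request("POST", "/", body=b"")
        return conn.getresponse().status
    finally:
        conn.close()


def diagnose(outside_status: int, control_status: int) -> list[str]:
    """Hypothetical helper: compare the two logged statuses with what the check needs."""
    statuses = (outside_status, control_status)
    findings = []
    if any(300 <= status < 400 for status in statuses):
        findings.append("redirect: answer the POST directly")
    if 503 in statuses:
        findings.append("503: check access to identity.anthropic.com")
    if outside_status not in (401, 403):
        findings.append(f"outside subject got {outside_status}, needs 401 or 403")
    if not 200 <= control_status < 300:
        findings.append(f"control subject got {control_status}, needs 2xx")
    return findings


# Needs network access; replace the host with your gateway's:
# print(empty_post_status("gateway.example.com"))

print(diagnose(outside_status=200, control_status=200))
# ['outside subject got 200, needs 401 or 403']
```

Run the probe from outside your network, so that a VPN or private DNS entry doesn't hide a reachability problem.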

Skip the check only if the gateway can't be reached from the internet yet or can't accept a token for your **Control subject** yet. If the gateway might accept tokens for a subject outside your organization, fix it before you connect it. To skip the check, select the **Skip the check** option, enter a **Reason for skipping**, and click **Connect without the check**. To run the check later, remove the gateway and connect it again; see [Removing and reconnecting a gateway](#removing-and-reconnecting-a-gateway).

### Removing and reconnecting a gateway

In the **Gateways** table, click **Remove** in the gateway's row and confirm with **Remove gateway**. Claude stops using the gateway at once. A connection that used the gateway stays in its bundle but stops working, and Claude reports [request blocked: this credential's audience isn't registered as a gateway for this organization](#request-blocked-this-credential%E2%80%99s-audience-isn%E2%80%99t-registered-as-a-gateway-for-this-organization) until the gateway is registered again.

To reconnect, click **Connect a gateway** in the **Gateways** section and enter the same address. Registering the address restores the existing connection, which is still in the bundle; the bundle step then offers only bundles the gateway isn't in.

## Errors Claude reports in the thread

When a request can't be sent with a federated credential, it fails with an HTTP status and a one-line reason, which Claude usually quotes. A reason with HTTP 403 or 502 can name the connection in parentheses, for example `("gateway.example.com")`, except in cases such as a channel where Claude has [channel-only access](/docs/claude-tag/admins/restrict-access#how-channel-only-works). The two 503 reasons don't name the connection.

Reasons that begin "request blocked" come with HTTP 403. The request was refused on purpose, and retrying won't help. A 503 is temporary. A 502 that begins "injection failed" usually means AWS, Google Cloud, or your authorization server refused the token exchange. A response from your gateway or from the cloud API itself reaches Claude as is, so Claude reports whatever status the other side returned.
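
These rules can be sketched as a first-pass sort of the status and reason Claude quotes. The `triage` function and its labels are hypothetical, and it assumes that a connection name, when present, appears as `("name")` somewhere in the reason.

```python
import re
from typing import Optional


def triage(status: int, reason: str) -> tuple[Optional[str], str]:
    """Hypothetical helper: return (connection name or None, next step)."""
    # Assumption: the name can appear anywhere in the reason as ("name").
    match = re.search(r'\("([^"]+)"\)', reason)
    name = match.group(1) if match else None

    if status == 403 and reason.startswith("request blocked"):
        return name, "refused on purpose: fix the cause, don't retry"
    if status == 503:
        return name, "temporary: retry later"
    if status == 502 and reason.startswith("injection failed"):
        return name, "exchange usually refused: check your own logs"
    # Anything else may be a response passed through from the other side.
    return name, "check the gateway or cloud API response"


print(triage(502, 'injection failed ("gateway.example.com")'))
# ('gateway.example.com', 'exchange usually refused: check your own logs')
```

The status alone isn't enough: a 403 from your gateway and a 403 that begins "request blocked" have different fixes.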

### request blocked: federated connections work only in agent sessions

**What you see**

Claude's request got HTTP 403 with a reason that starts with `request blocked: federated connections work only in agent sessions`, or with `request blocked: this credential only works in channel sessions, not personal ones`, which means the same thing.

**What it means**

Federated connections work only in agent sessions, such as a Slack channel, where Claude acts under your organization's [agent identity](/docs/claude-tag/concepts/agent-identity). The request came from a personal session, such as a [direct message](/docs/claude-tag/concepts/agent-identity#direct-message-channels) with `@Claude`. A personal session runs under a person's own account and has no agent identity for the token to name.

**How to resolve**

Use the connection from a channel where it applies. No setting enables federated connections in personal sessions.

### A connection fails in a channel with guests or a Slack Connect channel

**What you see**

In a channel that includes a Slack guest, or is shared with another company or across workspaces in your Enterprise Grid, Claude's request got an error such as one of these:

* HTTP 502 with the reason `injection failed: this connection isn't available in this channel`
* HTTP 502 with a reason that includes `no identity token was issued`
* HTTP 403 with the reason `denied by policy: proxy-supplied org credentials, header values, and re-routing are not available to channel-scoped sessions`
* HTTP 403 with a reason that begins `request blocked: no rule`

**What it means**

Claude can't use the connection in this channel, for a reason such as one of these:

* **Where the bundle is attached**: for example, a [channel rule](/docs/claude-tag/admins/attach-to-scope#attach-a-bundle-to-channels-by-name) alone isn't enough in these channels.
* **Channel only in a channel shared across workspaces**: [channel-only access](/docs/claude-tag/admins/restrict-access#how-channel-only-works) applies there even with no guest. A channel created at the Enterprise Grid organization level counts as shared across workspaces, even if it appears in only one.
* **The request came from a routine**: with a guest under **Channel only**, or in Slack Connect, a [routine](/docs/claude-tag/concepts/glossary#routine) can be refused even when the bundle is attached directly to the channel.

The `no rule` reason also appears when [the host isn't allowed](/docs/claude-tag/admins/troubleshooting#claude-says-a-host-isn%E2%80%99t-allowed-or-it-can%E2%80%99t-reach-the-internet).

**How to resolve**

If the guests or the other company's people should be able to have Claude use everything in the bundle, attach it as [Channels with guests and Slack Connect channels](/docs/claude-tag/admins/federated-access/limits#channels-with-guests-and-slack-connect-channels) describes, then ask again in a new thread. If they shouldn't, or if Claude can't use federated connections in that channel, ask from a channel that has no guests and isn't shared. If a routine is still refused, set it up in such a channel, and attach the bundle directly to that channel.

### request blocked: this credential's audience isn't registered as a gateway for this organization

**What you see**

Claude's request got HTTP 403 with this reason.

**What it means**

The gateway was removed from the **Gateways** table, but its connection is still in a bundle. Claude can't get a token for an address that isn't registered.

**How to resolve**

To keep the gateway, register the same address again; see [Removing and reconnecting a gateway](#removing-and-reconnecting-a-gateway). To drop it, delete the connection from its bundle, as [Manage federated connections on the Connectors tab](/docs/claude-tag/admins/federated-access/overview#manage-federated-connections-on-the-connectors-tab) describes.

### Claude says Google credentials are not enabled for this organization

**What you see**

Claude's request got HTTP 403 with the reason "request blocked: Google (gcp) credentials aren't enabled for this organization".

**What it means**

A Google Cloud identity is connected in a bundle, but Google Cloud federation is off for your organization.

**How to resolve**

Contact your Anthropic account team with the details under [Contact Anthropic](#contact-anthropic).

### Claude says a Google credential-minting endpoint was refused

**What you see**

Claude's request got HTTP 403 with the reason "request blocked: this credential has restrict_credential_minting set, so Google's credential-minting endpoints are refused".

**What it means**

The Google Cloud identity was connected with **Block requests that mint new credentials** selected, and Claude sent a request that [the block refuses](/docs/claude-tag/admins/federated-access/limits#what-the-credential-minting-block-refuses), such as one that creates keys, tokens, or other credentials.

**How to resolve**

If Claude doesn't need the request, you don't have to change anything. If Claude needs the request, and the request doesn't create or read credentials or change who has access, ask Claude to send it [in a form that the block allows](/docs/claude-tag/admins/federated-access/limits#what-the-credential-minting-block-refuses), such as separate calls instead of a batch, or REST instead of gRPC.

If Claude needs any other call that the block refuses, review the identity's IAM permissions first, because the block is a safeguard on top of IAM and not a replacement for it. The setting is chosen when the identity is connected, so in the **Cloud roles** table, click **Remove** in the identity's row, and connect the identity again with the **Block requests that mint new credentials** checkbox cleared.

### Claude says a POST with a form body was refused

**What you see**

Claude's request got HTTP 403 with a reason that begins "request blocked: this credential has restrict_credential_minting set, so a POST with a form body is refused".

**What it means**

The Google Cloud identity was connected with **Block requests that mint new credentials** selected, and Claude sent a `POST` labeled as a form. `curl -d` does that unless the command sets another `Content-Type`.

**How to resolve**

Ask Claude to send the body as JSON with the header `Content-Type: application/json`, or with the body's real content type.
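
With `curl`, that means adding `-H 'Content-Type: application/json'` next to `-d`. Python's `urllib` has the same default: it labels a body as `application/x-www-form-urlencoded` when the request sets no content type. This minimal sketch sets the header explicitly. The URL, payload, and `json_post` name are hypothetical, and it assumes the federated credential is attached to the request for Claude, so it sets no `Authorization` header.

```python
import json
from urllib.request import Request


def json_post(url: str, payload: dict) -> Request:
    """Hypothetical helper: build a POST labeled as JSON instead of as a form."""
    return Request(
        url,
        data=json.dumps(payload).encode("utf-8"),
        headers={"Content-Type": "application/json"},
        method="POST",
    )


# Hypothetical URL and payload. The request is built here but not sent.
request = json_post("https://example.googleapis.com/v1/items", {"name": "demo"})

# urllib stores header names with only the first letter capitalized.
print(request.get_header("Content-type"))  # application/json
```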

If a web page that Claude opened sends the request, and Claude doesn't need the Google Cloud identity on the request's host, you can allow that host without a credential.

> [!WARNING]
>
> On a [shared host](/docs/claude-tag/admins/federated-access/limits#shared-cloud-hosts) whose paths don't name your own bucket or project, allowing the host without a credential lets Claude send data to other Google customers' projects, and path patterns can't prevent it.

1. In the connection's [**Edit connection** dialog](/docs/claude-tag/admins/federated-access/overview#manage-federated-connections-on-the-connectors-tab), remove the host from **Allowed hosts**. If a wildcard such as `*.googleapis.com` covers the host, replace the wildcard with the hosts where Claude needs the identity. If no host would remain, remove the connection instead. Do the same for every other connection and connector in the channel that covers the host.
2. [Add the host as an allowed domain](/docs/claude-tag/admins/add-connections#add-a-domain). A new entry is **Read-only**, so set these under **Advanced** before you click **Add**:
   * **Methods**: select **Custom**, and choose `POST` and the other methods that Claude needs on that host.
   * **Paths**: for a [shared host](/docs/claude-tag/admins/federated-access/limits#shared-cloud-hosts) such as `storage.googleapis.com`, fill in **Path patterns (optional)** with the start of each path that Claude needs, as in `^/example-bucket/`. The entry's limits apply even when the channel's [environment](/docs/claude-tag/concepts/glossary#environment) allows the host.
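
Before you save a path pattern, try it against paths that should and shouldn't match. Each pattern is an RE2 regular expression, compared with the request's decoded path without its query string, and it can match anywhere in the path. This sketch uses Python's `re` dialect as a stand-in for RE2. The sample paths and `path_allowed` are hypothetical.

```python
import re


def path_allowed(path: str, patterns: list[str]) -> bool:
    """Hypothetical helper. Returns True if any pattern is found in the path."""
    return any(re.search(pattern, path) for pattern in patterns)


anchored = [r"^/example-bucket/"]
print(path_allowed("/example-bucket/report.csv", anchored))    # True
print(path_allowed("/example-bucket-2/report.csv", anchored))  # False
print(path_allowed("/other/example-bucket/a.csv", anchored))   # False

# Without "^" or the trailing slash, paths in other buckets also match.
loose = [r"/example-bucket"]
print(path_allowed("/example-bucket-2/report.csv", loose))     # True
print(path_allowed("/other/example-bucket/a.csv", loose))      # True
```

The leading `^` and the trailing `/` are what keep the entry to one bucket on a shared host.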

### request blocked: this Google credential only works for requests to Google API hosts

**What you see**

Claude's request got HTTP 403 with this reason.

**What it means**

Claude tried to send a Google Cloud credential to a host Google doesn't serve. The credential is attached only to `googleapis.com`, its subdomains, and subdomains of `clients6.google.com`.

**How to resolve**

If the target is a Google API, check the host Claude used. If it isn't, the request needs a different connection.
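
To check the host, you can apply the rule above to the URL Claude used. This is a minimal sketch of that rule; the function name and sample URLs are hypothetical.

```python
from urllib.parse import urlsplit


def is_google_api_host(url: str) -> bool:
    """Hypothetical helper: would the credential be attached to this URL's host?"""
    host = urlsplit(url).hostname or ""  # hostname is already lowercased
    # googleapis.com counts itself; clients6.google.com counts subdomains only.
    return host == "googleapis.com" or host.endswith(
        (".googleapis.com", ".clients6.google.com")
    )


print(is_google_api_host("https://storage.googleapis.com/example-bucket/a"))  # True
print(is_google_api_host("https://clients6.google.com/"))                     # False
print(is_google_api_host("https://googleapis.com.example.com/"))              # False
```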

### request blocked: this credential's allowed hosts include its own token endpoint

**What you see**

Claude's request got HTTP 403 with the reason "request blocked: this credential's allowed hosts include its own token endpoint; an admin must remove the token endpoint's host from the allowed hosts".

**What it means**

The authorization server connection's allowed hosts cover the token endpoint's own host, for example through a wildcard such as `*.example.com` that covers `auth.example.com`, and the connection lists no allowed API paths. The connect dialog accepts such hosts only when you also list **Allowed API paths**, so you shouldn't normally see this message, but the same rule is checked again on every request. The access token your server returns must never be sent back to the server that issued it, so every request with this connection is refused until an admin fixes it.

**How to resolve**

Open the connection's **Edit connection** dialog, as [Manage federated connections on the Connectors tab](/docs/claude-tag/admins/federated-access/overview#manage-federated-connections-on-the-connectors-tab) describes, and set **Allowed hosts** to only the APIs Claude calls with the returned token, for example `api.example.com`, with no wildcard that covers the token endpoint's host. If the API and the token endpoint share a host, use a different host for one of them, or [remove the server and connect it again](/docs/claude-tag/admins/federated-access/authorization-server#change-the-allowed-api-paths-or-scope) with **Allowed API paths** listed.
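
To find the entries to remove, you can test each allowed host against the token endpoint. A wildcard as the leftmost label matches any subdomain. The function names and sample hosts are hypothetical.

```python
from urllib.parse import urlsplit


def covers(entry: str, host: str) -> bool:
    """A wildcard such as "*.example.com" matches any subdomain."""
    entry, host = entry.lower(), host.lower()
    if entry.startswith("*."):
        return host.endswith(entry[1:])  # keep the dot: ".example.com"
    return host == entry


def entries_to_remove(allowed_hosts: list[str], token_endpoint: str) -> list[str]:
    """Hypothetical helper: allowed hosts that cover the token endpoint's host."""
    host = urlsplit(token_endpoint).hostname or ""
    return [entry for entry in allowed_hosts if covers(entry, host)]


endpoint = "https://auth.example.com/oauth2/token"
print(entries_to_remove(["api.example.com", "*.example.com"], endpoint))
# ['*.example.com']
print(entries_to_remove(["api.example.com"], endpoint))
# []
```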

### request blocked: this credential lists allowed API paths

**What you see**

Claude's request got HTTP 403 with the reason "request blocked: this credential lists allowed API paths, and this path is not under one of them or could not be read safely".

**What it means**

The request's path isn't under any of the authorization server connection's **Allowed API paths**, or contains something that [**Allowed API paths** can't contain](/docs/claude-tag/admins/federated-access/limits#authorization-servers). Capitalization must match, and `*` matches only a literal `*`, so a listed path of `/*` doesn't cover `/graphql`.

**How to resolve**

Compare the path Claude used with the **Allowed API paths** in your own records.

* **Claude used the wrong path**: have Claude use one under a listed path.
* **Claude needs a path that isn't listed**: [change the allowed API paths](/docs/claude-tag/admins/federated-access/authorization-server#change-the-allowed-api-paths-or-scope). Changing **Path prefixes** in the **Edit connection** dialog doesn't add the path.
* **The path contains something that can't be listed, or is in the token endpoint's folder**: have Claude use another path, or put the API on a different host and [connect the server again](/docs/claude-tag/admins/federated-access/authorization-server#change-the-allowed-api-paths-or-scope) with **Allowed API hosts** that don't cover the token endpoint's host.

### credential injection temporarily unavailable; retry the request

**What you see**

Claude's request got HTTP 503 with this reason, or with "injection capacity exceeded; retry the request".

**What it means**

Something was briefly unavailable. Anthropic's identity service, your cloud provider's token exchange, or your authorization server answered with a server error (5xx) or 429, or timed out. Requests can also be held back for a short time after a failure moments earlier, or your organization may have reached its [limit on new identity tokens](/docs/claude-tag/admins/federated-access/limits#identity-token).

**How to resolve**

Ask Claude to retry after a minute. If one connection keeps failing this way, check that your authorization server or cloud provider is reachable and healthy, then contact your Anthropic account team with the details under [Contact Anthropic](#contact-anthropic).
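
If Claude runs a script that makes many calls, the same advice can be sketched as a small retry loop. It assumes a hypothetical `send` function that returns the status and the reason text; the attempt count is an arbitrary choice.

```python
import time
from typing import Callable

TEMPORARY_REASONS = (
    "credential injection temporarily unavailable",
    "injection capacity exceeded",
)


def send_with_retry(
    send: Callable[[], tuple[int, str]],
    attempts: int = 3,  # Assumption: arbitrary cap on total tries.
    wait_seconds: float = 60,
    sleep: Callable[[float], None] = time.sleep,
) -> tuple[int, str]:
    """Hypothetical helper: retry only the two temporary 503 reasons."""
    status, reason = send()
    for _ in range(attempts - 1):
        if status != 503 or not reason.startswith(TEMPORARY_REASONS):
            break
        sleep(wait_seconds)
        status, reason = send()
    return status, reason


# Stand-in responses, with the wait skipped for the demo.
responses = iter([(503, "injection capacity exceeded; retry the request"), (200, "")])
print(send_with_retry(lambda: next(responses), sleep=lambda seconds: None))
# (200, '')
```

The loop matches the reason as well as the status, so it leaves alone a 503 that your gateway or the cloud API returned itself.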

### injection failed

**What you see**

Claude's request got HTTP 502 with a reason that begins `injection failed ("<connection name>")`. The reason can end there, or go on to say that the sign-in was refused, that no identity token was issued, or that the connection isn't available in this channel. The name can be missing, for example in a channel where Claude has [channel-only access](/docs/claude-tag/admins/restrict-access#how-channel-only-works).

For an AWS connection whose reason is about the hostname, a public AWS page, the size of the body, or chunked signing, see [An AWS request fails after a successful sign-in](#an-aws-request-fails-after-a-successful-sign-in) instead.

**What it means**

Most often, the system Claude's identity token was presented to refused the exchange. AWS refused `AssumeRoleWithWebIdentity`, Google Cloud's token exchange refused the token, or your authorization server answered the grant with an error. If the reason says that the sign-in was refused, one of these refusals is the cause. The reason doesn't say why the exchange was refused, but your own logs can.

**How to resolve**

If the reason says that no identity token was issued or that the connection isn't available in this channel, do what the reason says, or check [where the connection applies](/docs/claude-tag/admins/federated-access/overview#manage-federated-connections-on-the-connectors-tab). For either reason in a channel that has guests or is shared, see [A connection fails in a channel with guests or a Slack Connect channel](#a-connection-fails-in-a-channel-with-guests-or-a-slack-connect-channel). For other reasons, if the connection works in other channels, first check that [your rule allows this channel's agent](#a-connection-works-in-one-channel-but-not-in-a-new-one).

Look up the refusal where it happened and fix the configuration it names.

| Connection | Where to look | Entry |
| :- | :- | :- |
| AWS role | CloudTrail, the `AssumeRoleWithWebIdentity` event for the role, in the US East (N. Virginia) region or a multi-region trail | [AWS refuses AssumeRoleWithWebIdentity](#aws-refuses-assumerolewithwebidentity) if the event failed, or if the reason says that the sign-in was refused, even when you find no event. Otherwise, when the event succeeded or there is no new event, [An AWS request fails after a successful sign-in](#an-aws-request-fails-after-a-successful-sign-in). |
| Google Cloud identity | Cloud Audit Logs, the Security Token Service API entry for the token exchange and, if you named a service account, the IAM Service Account Credentials API entry. If you use VPC Service Controls, also check the Policy Denied audit log. | [Google Cloud refuses the token exchange](#google-cloud-refuses-the-token-exchange) |
| Authorization server | Your server's log for the `POST` to the token endpoint | [Your authorization server rejects the grant](#your-authorization-server-rejects-the-grant) |

Allow for log delivery delay before concluding there was no attempt. If your logs still show no attempt at the time of the request:

* **AWS role**: unless the reason says that the sign-in was refused, no new event can also mean Claude reused credentials from an earlier sign-in. See [An AWS request fails after a successful sign-in](#an-aws-request-fails-after-a-successful-sign-in).
* **Google Cloud identity**: no entry can also mean that Google refused the exchange without logging it. See [Google Cloud refuses the token exchange](#google-cloud-refuses-the-token-exchange).
* **Otherwise**: if the reason doesn't say that the sign-in was refused, the token wasn't issued. [Contact Anthropic](#contact-anthropic) with the details listed there.

If your gateway refuses the token, its own response reaches Claude, so Claude reports the status your gateway returned, usually 401 or 403; see [Your gateway rejects every token](#your-gateway-rejects-every-token).
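
The routing in this entry can be sketched as a small lookup, which may help if you keep a runbook. The function name `next_entry`, the connection labels, and the `log` values are hypothetical names for this sketch, and it assumes you already waited out log delivery delay.

```python
def next_entry(connection: str, log: str, reason_says_refused: bool) -> str:
    """Pick the entry to read next for an `injection failed` error.

    connection: "aws", "gcp", or "auth_server" (hypothetical labels).
    log: "failed", "succeeded", or "none" (hypothetical labels).
    """
    if connection == "aws":
        # A refused sign-in points at the trust setup even with no event.
        if log == "failed" or reason_says_refused:
            return "AWS refuses AssumeRoleWithWebIdentity"
        return "An AWS request fails after a successful sign-in"
    if connection == "gcp":
        # Google can refuse an exchange without logging it.
        return "Google Cloud refuses the token exchange"
    if connection == "auth_server":
        # No attempt and no refusal means the token wasn't issued.
        if log == "none" and not reason_says_refused:
            return "Contact Anthropic"
        return "Your authorization server rejects the grant"
    raise ValueError(f"unknown connection type: {connection}")


print(next_entry("aws", "none", reason_says_refused=True))
```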

### A connection works in one channel but not in a new one

**What you see**

In the new channel, Claude reports [injection failed](#injection-failed) for an AWS role, Google Cloud identity, or authorization server, or a 401 or 403 from your gateway or a Google API. The same request works in another channel.

**What it means**

If your trust policy, attribute condition, IAM grant, VPC Service Controls rule, gateway, or authorization server lists exact [subjects](/docs/claude-tag/admins/federated-access/token-reference#subject), it refuses each new agent until you add that agent's subject. A new channel gets its own agent, except in cases such as a public channel shared across workspaces in your Enterprise Grid. Each group DM also gets its own agent, and so does each [direct message from a member without a Claude account](/docs/claude-tag/admins/restrict-access#direct-messages-from-members-without-a-claude-account).

**How to resolve**

Before you add a subject to any rule, check that it starts with your [**Subject prefix**](/docs/claude-tag/admins/federated-access/token-reference#subject), `wimse://identity.anthropic.com/org/<your organization ID>/agent/`, and don't add one that fails this check.
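
A minimal sketch of this check follows. The function names, the organization ID `example-org`, and the agent ID `cagt_example` are hypothetical; substitute your own values from the console.

```python
def subject_prefix(org_id: str) -> str:
    """Build the Subject prefix, including the trailing /agent/."""
    return f"wimse://identity.anthropic.com/org/{org_id}/agent/"


def safe_to_add(subject: str, org_id: str) -> bool:
    """True only if the subject starts with the prefix and has an agent ID after it."""
    prefix = subject_prefix(org_id)
    return subject.startswith(prefix) and len(subject) > len(prefix)


# Hypothetical IDs, for illustration only.
own = subject_prefix("example-org") + "cagt_example"
other = subject_prefix("example-org-2") + "cagt_example"
print(safe_to_add(own, "example-org"))    # True
print(safe_to_add(other, "example-org"))  # False
```

The trailing `/agent/` matters: without it, an organization ID that merely begins with yours would also match.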

If your logs or the error show that the request carried no token, see [Requests from Claude arrive with no token](#requests-from-claude-arrive-with-no-token).

Otherwise, if Claude should use the connection there, [find the new agent's full subject and add it to each rule that lists agents](#your-gateway-trust-policy-or-iam-binding-pins-a-full-agent-subject), then ask Claude to retry. For an AWS role or Google Cloud identity, look for the subject in the CloudTrail or Cloud Audit Logs entry for the sign-in. Google keeps those logs off by default, so [turn on Data Access audit logs for the Security Token Service API and the API that Claude calls](/docs/claude-tag/admins/federated-access/gcp#verify-the-connection) and have Claude send the request again. If you still can't find the subject, [contact Anthropic](#contact-anthropic).

> [!WARNING]
>
> After a public channel is shared inside your Enterprise Grid, [other sessions can use its agent ID](/docs/claude-tag/admins/federated-access/token-reference#subject), such as sessions in other public channels shared the same way. A rule pinned to that agent's subject accepts tokens from all of them.

If the reason says that no identity token was issued or that the connection isn't available in this channel, or your rule doesn't list exact subjects, check instead that the [connection applies to the new channel](/docs/claude-tag/admins/federated-access/overview#manage-federated-connections-on-the-connectors-tab). If the channel has guests or is shared, also see [A connection fails in a channel with guests or a Slack Connect channel](#a-connection-fails-in-a-channel-with-guests-or-a-slack-connect-channel). If the connection applies and Claude still gets a 401 or 403, check whether [Claude's requests arrive with no token](#requests-from-claude-arrive-with-no-token).

### An AWS request fails after a successful sign-in

**What you see**

Claude's request to an AWS service got HTTP 502 with a reason that begins `injection failed ("<connection name>")`. The name can be missing, for example in a channel where Claude has [channel-only access](/docs/claude-tag/admins/restrict-access#how-channel-only-works). CloudTrail shows that the role's `AssumeRoleWithWebIdentity` event succeeded, or shows no new event because Claude was reusing credentials from an earlier sign-in. Other kinds of request with the same connection may still work. The failure repeats for one kind of request, for example every call to one host or every upload to S3.

**What it means**

The sign-in worked, but [Agent Proxy](/docs/claude-tag/concepts/agent-identity#agent-proxy) couldn't sign the request with the role's credentials, so it never left for AWS. The rest of the reason says which of these applies:

* **A hostname with no usable region.** Agent Proxy reads the AWS service and signing region from the hostname, so the region must be the last label before `amazonaws.com`, as in `service.region.amazonaws.com`, `my-bucket.s3.us-east-1.amazonaws.com`, or `api.ecr.us-east-1.amazonaws.com`. The [AWS SigV4 credential](/docs/claude-tag/admins/connections/custom#aws-sigv4) section lists the hostname forms Agent Proxy signs, including the services it signs with no region.
* **A public AWS page.** `awscli.amazonaws.com`, `ip-ranges.amazonaws.com`, and `checkip.amazonaws.com` take no AWS credential, and Agent Proxy can't sign requests to them. Those requests fail when the connection's **Allowed hosts** cover them, as `*.amazonaws.com` does. The reason text can say that the hostname has no region.
* **A large request to a service other than S3 with no content hash.** When a request has no `x-amz-content-sha256` header, Agent Proxy hashes the body before signing and refuses a body over 1 MB (1,048,576 bytes). The AWS CLI and SDKs add that header for S3 but usually not for other services.
* **An S3 upload with signed chunks.** Agent Proxy signs the uploads the AWS CLI and SDKs send by default, including an upload sent in chunks with a checksum trailer. It can't sign an upload whose chunks the client signs one by one, which the CLI and SDKs do only when payload signing is turned on for the profile. The reason text reads `chunked signing (<mode>) is not supported through the proxy`.
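
The first three causes can be screened from the request alone. This is a rough sketch, not Agent Proxy's own logic: `likely_cause` is a hypothetical helper, the region pattern is an assumption, and it also flags the services that Agent Proxy signs with no region, so check those against the list of hostname forms.

```python
import re
from typing import Iterable, Optional

PUBLIC_PAGES = {
    "awscli.amazonaws.com",
    "ip-ranges.amazonaws.com",
    "checkip.amazonaws.com",
}
MAX_UNHASHED_BODY = 1_048_576  # 1 MB
# Assumption: region labels look like us-east-1 or us-gov-west-1.
REGION = re.compile(r"[a-z]{2}(-[a-z]+)+-\d+")


def likely_cause(host: str, body_size: int, headers: Iterable[str]) -> Optional[str]:
    """Return the first matching cause, or None if none of the three applies."""
    host = host.lower()
    if host in PUBLIC_PAGES:
        return "public AWS page"
    # The region must be the last label before amazonaws.com.
    last_label = host.removesuffix(".amazonaws.com").split(".")[-1]
    if not REGION.fullmatch(last_label):
        return "no usable region"
    names = {name.lower() for name in headers}
    if "x-amz-content-sha256" not in names and body_size > MAX_UNHASHED_BODY:
        return "large body with no content hash"
    return None


print(likely_cause("api.ecr.us-east-1.amazonaws.com", 2_000_000, []))
```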

**How to resolve**

| Cause | Do this |
| :- | :- |
| Hostname with no usable region | Use the service's regional endpoint, `service.region.amazonaws.com` (for S3, also `bucket.s3.region.amazonaws.com`), and make sure that host is in the connection's **Allowed hosts**. A host that exists only with the region before the service name, such as an OpenSearch domain endpoint, can't be reached through a federated connection. [Contact Anthropic](#contact-anthropic) with the hostname. |
| Public AWS page | In the connection's [**Edit connection** dialog](/docs/claude-tag/admins/federated-access/overview#manage-federated-connections-on-the-connectors-tab), narrow **Allowed hosts** to the service hosts Claude needs. If Claude then says that the page's host isn't allowed, [add it as an allowed domain](/docs/claude-tag/admins/add-connections#add-a-domain). |
| Large request to a service other than S3 | Keep the body under 1 MB, or have Claude send the request with an `x-amz-content-sha256` header set to the hex SHA-256 of the body, for example with `curl`. For large data, upload to S3 and pass a reference instead. |
| S3 upload with signed chunks | Have Claude remove `payload_signing_enabled = true` from the profile in `~/.aws/config`, or add `request_checksum_calculation = WHEN_REQUIRED` to that profile as the reason text suggests, then retry. Either change makes the client send the upload in a form Agent Proxy signs. If the upload still fails, [contact Anthropic](#contact-anthropic). |
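
The last two fixes might look like the following sketch. Both function names and the sample profile are hypothetical. The second function returns the edited text instead of writing `~/.aws/config`, because `configparser` drops comments when it writes.

```python
import configparser
import hashlib
import io


def content_hash_header(body: bytes) -> dict:
    """Header for a large request: the hex SHA-256 of the exact bytes sent."""
    return {"x-amz-content-sha256": hashlib.sha256(body).hexdigest()}


def with_checksum_setting(config_text: str, section: str) -> str:
    """Return AWS config text with the checksum setting added to one profile."""
    parser = configparser.ConfigParser(interpolation=None)
    parser.read_string(config_text)
    parser.set(section, "request_checksum_calculation", "WHEN_REQUIRED")
    out = io.StringIO()
    parser.write(out)
    return out.getvalue()


# Hypothetical body and profile, for illustration only.
print(content_hash_header(b"hello"))
print(with_checksum_setting("[default]\nregion = us-east-1\n", "default"))
```

Hash the body exactly as it's sent; any later change to the bytes makes the header wrong.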

### The cloud API answers 403 after a successful exchange

**What you see**

Claude reports a 403 from an AWS or Google API, with the provider's own error body rather than a reason beginning "request blocked".

**What it means**

The token exchange worked and Claude called the API with the exchanged credential, but the API refused the call for a reason such as one of these:

* **A missing permission.** The role or identity lacks permission for that action.
* **A Google API that needs an OAuth scope of its own.** For Google Cloud, the exchange always requests the `https://www.googleapis.com/auth/cloud-platform` scope, and there's no setting to change it. Google Cloud APIs accept that scope, and IAM decides what the credential can do on those APIs. APIs that need an OAuth scope of their own, such as the Google Drive, Calendar, and Gmail APIs, answer 403 for insufficient scopes whatever IAM allows.
* **A VPC Service Controls perimeter.** Google's error says `Request is prohibited by organization's policy`.

If the 403 comes from a Google Cloud API, such as Cloud Storage, the OAuth scope isn't the cause, so check the permission or the perimeter. If the 403 comes from an API that needs an OAuth scope of its own, such as the Google Drive, Calendar, or Gmail API, the cause is the OAuth scope.

**How to resolve**

* **A missing permission.** Grant the IAM permission to the AWS role, the Google Cloud service account, or the federated identity when no service account is named. Then ask Claude to try again. For AWS, the new permission applies without a new sign-in.
* **A Google API that needs an OAuth scope of its own.** A federated connection can't reach that API. To connect Google Drive, Calendar, or Gmail another way, see [Choose OAuth or a service account](/docs/claude-tag/admins/connections/google#choose-oauth-or-a-service-account). If a channel gets both that connection and the federated connection, keep the two from covering the same host; see [Which credential wins](/docs/claude-tag/admins/attach-to-scope#which-credential-wins).
* **A VPC Service Controls perimeter.** [Add an ingress rule](/docs/claude-tag/admins/federated-access/gcp#allow-the-connection-through-a-vpc-service-controls-perimeter) for the API.

If the role or identity already has the permission, check for these causes:

* **Revoked AWS sessions.** After you revoke a role's sessions, AWS denies requests until Claude signs in again. Claude does that within about five minutes if AWS keeps answering requests with 403.
* **Another AWS policy.** Check whether a bucket policy, permissions boundary, or service control policy denies the action.
* **No token.** Check whether [Claude's requests arrive with no token](#requests-from-claude-arrive-with-no-token).

### upstream request failed

**What you see**

Claude's request to your gateway or API got HTTP 502 with the reason `upstream request failed`.

**What it means**

Claude got no answer from the host it called. Either it couldn't connect, or the connection closed or timed out before a valid response arrived.

**How to resolve**

Check each of these for the gateway or API:

* Its host name resolves in public DNS to a public IP address
* Its TLS certificate hasn't expired, matches the host name, and comes from a public certificate authority
* It's running and [accepts traffic from Anthropic](/docs/claude-tag/admins/network-requirements)
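
The DNS and certificate checks can be approximated with a short script. The function names are hypothetical, and the sketch assumes you run it from outside your network on a machine whose trust store holds only public certificate authorities; otherwise internal DNS or a private authority can hide the problem.

```python
import ipaddress
import socket
import ssl
import sys


def all_public(addresses: list) -> bool:
    """True if there is at least one address and every one is globally routable."""
    return bool(addresses) and all(
        ipaddress.ip_address(address).is_global for address in addresses
    )


def check_host(host: str, port: int = 443) -> str:
    """Resolve the host, complete a verified TLS handshake, and return the expiry."""
    infos = socket.getaddrinfo(host, port, type=socket.SOCK_STREAM)
    addresses = sorted({info[4][0] for info in infos})
    if not all_public(addresses):
        raise RuntimeError(f"non-public address among {addresses}")
    # The default context checks the chain, the expiry, and the host name.
    context = ssl.create_default_context()
    with socket.create_connection((host, port), timeout=10) as sock:
        with context.wrap_socket(sock, server_hostname=host) as tls:
            return tls.getpeercert()["notAfter"]


if __name__ == "__main__" and len(sys.argv) > 1:
    print("certificate valid until", check_host(sys.argv[1]))
```

A pass from your machine doesn't show that the host accepts traffic from Anthropic, so check that separately.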

The request might have arrived even though Claude got no answer. If the request changes data, check your logs before you ask Claude to retry.

## Rejections in your own logs

### Requests from Claude arrive with no token

**What you see**

Your gateway or API gets requests from Claude with no token, or AWS or Google Cloud refuses them because they carry no valid credentials. Other kinds of request to the same host can still work, for example `POST` when `GET` fails.

**What it means**

An [allowed domain](/docs/claude-tag/admins/add-connections#add-a-domain) also covers the host, including through a wildcard or a `*` entry. A domain entry attaches no credential, and Agent Proxy uses it instead of the federated connection for the requests it allows when either of these is true:

* **Narrower scope**: the domain entry applies at a narrower [scope](/docs/claude-tag/concepts/glossary#scope) than the connection, such as the channel when the connection applies to the workspace
* **Same scope, added first**: both apply at the same scope, and the domain entry was added before the connection

A bundle that reaches the channel through a [channel rule](/docs/claude-tag/admins/attach-to-scope#attach-a-bundle-to-channels-by-name) counts as applied at the channel.

A request also goes out with no token when the connection doesn't cover it and the channel's [environment](/docs/claude-tag/concepts/glossary#environment) allows the host.

**How to resolve**

Remove the domain entry, or change it so that it no longer covers the connection's hosts. The connection allows the requests it covers without a domain entry. If no domain entry covers the host, check the connection's **Allowed hosts**, **Methods**, and **Path prefixes**.

To keep an entry that covers other hosts too, such as `*`, apply the connection's bundle at the entry's scope or a narrower one. Then remove the entry and add it again with the same settings, so that the connection is the older of the two.
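
The two precedence conditions, and why re-adding the entry helps, can be modeled in a few lines. This is a sketch of the rule as described in this entry, not Agent Proxy's code. The `Entry` type and the `added` counter are hypothetical, and it assumes only the workspace and channel scopes.

```python
from dataclasses import dataclass

# Assumption: only two scopes; a higher rank is narrower.
SCOPE_RANK = {"workspace": 0, "channel": 1}


@dataclass
class Entry:
    scope: str
    added: int  # Hypothetical order of creation; lower is older.


def domain_entry_wins(domain: Entry, connection: Entry) -> bool:
    """True if the request goes out with no token."""
    d, c = SCOPE_RANK[domain.scope], SCOPE_RANK[connection.scope]
    narrower = d > c
    same_scope_added_first = d == c and domain.added < connection.added
    return narrower or same_scope_added_first


connection = Entry("channel", added=2)
print(domain_entry_wins(Entry("channel", added=1), connection))  # True
# After the entry is removed and added again, the connection is older.
print(domain_entry_wins(Entry("channel", added=3), connection))  # False
```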

### Your gateway rejects every token

**What you see**

Every request from Claude gets 401 or 403 from your gateway, including the connection check's token for the **Control subject**.

**What it means**

One of the standard token checks is configured with the wrong value. The fastest way to find it is your gateway's log of the failing check; if your gateway logs nothing, work through the checks below in order. The values to compare against are shown in the **Connect a gateway** dialog before you enter an address, as described on [Connect a gateway](/docs/claude-tag/admins/federated-access/connect-a-gateway#copy-the-values-and-deploy-the-gateway).

**How to resolve**

| Check | What to confirm |
| :- | :- |
| Audience | The `aud` claim is a JSON array with one element, your gateway address exactly as the console stored it: `https://` plus the lowercase host, no path or trailing slash. Use your library's audience option rather than comparing the raw claim to a string. |
| Issuer | Exactly `https://identity.anthropic.com/agents`, including the path. A verifier configured with any other issuer value, such as the bare host, a different path, or a trailing slash, rejects every token, including the connection check's token. |
| Signing keys | Fetched from the JSON Web Key Set (JWKS) named in `https://identity.anthropic.com/agents/.well-known/openid-configuration`. Accept ES256 only. Select the key by `kid`, and refetch the JWKS on an unknown `kid` before rejecting. |
| Time | The token expires 10 minutes after issue (`exp`) and is valid from 15 seconds before issue (`nbf`). Check `exp`, allowing up to 60 seconds of clock skew, and make sure your gateway's clock is right. |
| Subject | The subject check accepts your listed agents' full subjects and the **Control subject**, or at minimum every subject starting with your **Subject prefix**, `wimse://identity.anthropic.com/org/<your organization ID>/agent/`, including the `/agent/`. A list that omits the **Control subject** fails the connection check, and a list that omits an agent rejects that agent's requests. |
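
If your gateway doesn't log which check failed, a diagnostic like the following sketch can name it. It does **not** verify the signature, so it can't replace your JWT library; it assumes the header and claims are already decoded. The function name, gateway address, organization ID, agent ID, and timestamps are hypothetical, and it uses the minimum (prefix) form of the subject check.

```python
from typing import Optional

ISSUER = "https://identity.anthropic.com/agents"
SKEW_SECONDS = 60


def failed_check(header: dict, claims: dict, audience: str,
                 prefix: str, now: float) -> Optional[str]:
    """Name the first failing check. Diagnostic only: no signature verification."""
    aud = claims.get("aud") or []
    # aud is an array, so test membership instead of comparing it to a string.
    if audience not in ([aud] if isinstance(aud, str) else aud):
        return "audience"
    if claims.get("iss") != ISSUER:
        return "issuer"
    if header.get("alg") != "ES256":
        return "algorithm"
    if now > claims.get("exp", 0) + SKEW_SECONDS:
        return "time"
    if now < claims.get("nbf", 0) - SKEW_SECONDS:
        return "time"
    if not claims.get("sub", "").startswith(prefix):
        return "subject"
    return None


# Hypothetical values, for illustration only.
PREFIX = "wimse://identity.anthropic.com/org/example-org/agent/"
claims = {
    "aud": ["https://gateway.example.com"],
    "iss": ISSUER,
    "sub": PREFIX + "cagt_example",
    "nbf": 985,   # 15 seconds before an issue time of 1000
    "exp": 1600,  # 10 minutes after it
}
# A trailing slash on the configured audience is enough to fail.
print(failed_check({"alg": "ES256"}, claims,
                   "https://gateway.example.com/", PREFIX, 1100))  # audience
```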

### Your gateway sees the same token ID on many requests

**What you see**

Requests within a few minutes of each other carry a token with the same `jti`. A gateway that treats a repeated `jti` as a replay rejects almost everything.

**What it means**

This is normal. Claude reuses a token for a session's requests to the same gateway for about five minutes, or until your gateway answers 401 to it. A plain 403 from your gateway doesn't refresh the token. A busy session can use many tokens at the same time, so you also see new token IDs within those minutes. Exchanges are different: Google Cloud and an authorization server each see a token once per exchange.
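
A quick sketch shows why a replay cache does so much damage here. The function name, the token IDs, and the traffic pattern (100 requests on two tokens) are hypothetical.

```python
def rejected_by_replay_cache(jtis: list) -> int:
    """Count the requests a gateway would refuse if each jti were single-use."""
    seen = set()
    rejected = 0
    for jti in jtis:
        if jti in seen:
            rejected += 1
        seen.add(jti)
    return rejected


# Hypothetical traffic: two tokens, each reused for 50 requests.
requests = ["token-a"] * 50 + ["token-b"] * 50
print(rejected_by_replay_cache(requests))  # 98
```

Only the first request on each token gets through.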

**How to resolve**

Don't treat a repeated `jti` as a replay at a gateway. Rely on the signature, audience, expiry, and subject checks.

### Your gateway, trust policy, or IAM binding pins a full agent subject

**What you see**

You see one of these:

* The connection check passed, but Claude's requests from a channel get 403 from your gateway.
* A gateway mapping, AWS trust policy condition, Google Cloud IAM binding, or VPC Service Controls rule that matched a full subject ending in `/agent/cagt_...` stopped matching. That can happen after the Slack channel is deleted and recreated, or after it's shared with another workspace in your Enterprise Grid or stops being shared.

**What it means**

Your rule accepts only specific agents. The connection check's **Control subject** is a reserved agent, so a rule that lists it can pass the check and still reject real agents.

An agent ID can also change. Deleting and recreating a channel creates a new agent, so a pinned subject no longer matches that channel's tokens. The same can happen when a channel is [shared with another workspace in your Enterprise Grid](/docs/claude-tag/admins/federated-access/token-reference#subject) or stops being shared.

By default, the sample gateway accepts only the subjects listed in its configuration, and it logs the verified subject of each agent it rejects.

**How to resolve**

If you pin exact subjects, keep the list current. [Copy the channel's subject from its **Advanced** tab](/docs/claude-tag/admins/federated-access/token-reference#find-the-subject-for-a-channel). If the tab doesn't show one, or your rule already lists it, log the verified subject of each rejected request. A logged subject can belong to [an agent that several channels share](/docs/claude-tag/admins/federated-access/token-reference#find-the-subject-for-a-channel). Before you add a new agent's full subject to your rule, check that it starts with your **Subject prefix**, `wimse://identity.anthropic.com/org/<your organization ID>/agent/`. Don't add a subject that fails this check, and remove any listed subject that fails it.

For a gateway, also add the **Control subject** with no access. Update the rule whenever a channel's agent ID changes, for example when the channel is deleted and recreated or its sharing changes. If keeping the list current isn't practical, accept every subject that starts with your **Subject prefix** instead, which is the minimum form of the subject check. In the sample gateway, that is an `organization_principals` entry in `config.yaml`.
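
One way to keep a pinned list current is to compare it with the verified subjects you logged as rejected. In this sketch, `audit_subjects` and all IDs are hypothetical, and it assumes you already collected both sets.

```python
def audit_subjects(listed: set, rejected: set, prefix: str) -> dict:
    """Split subjects into ones to remove from the rule and ones to review."""
    return {
        # Listed subjects outside your Subject prefix shouldn't stay in the rule.
        "remove": sorted(s for s in listed if not s.startswith(prefix)),
        # Your own agents that were rejected and aren't listed yet.
        "review": sorted(s for s in rejected - listed if s.startswith(prefix)),
    }


# Hypothetical organization and agent IDs, for illustration only.
PREFIX = "wimse://identity.anthropic.com/org/example-org/agent/"
FOREIGN = "wimse://identity.anthropic.com/org/other-org/agent/"
result = audit_subjects(
    listed={PREFIX + "cagt_old", FOREIGN + "cagt_x"},
    rejected={PREFIX + "cagt_new", FOREIGN + "cagt_y"},
    prefix=PREFIX,
)
print(result)
```

Review each candidate instead of adding it automatically, because a logged subject can belong to an agent that several channels share.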

### AWS refuses AssumeRoleWithWebIdentity

**What you see**

Claude reports `injection failed` with HTTP 502, and CloudTrail shows an `AssumeRoleWithWebIdentity` event for the role with an error code. If the reason says that the sign-in was refused and you find no event, check the settings for both `InvalidIdentityToken` and `AccessDenied`.

**What it means**

AWS Security Token Service (STS) refused to issue credentials for Claude's token because the trust relationship between your role and Anthropic's issuer is misconfigured.

**How to resolve**

| CloudTrail error | What to confirm |
| :- | :- |
| `InvalidIdentityToken` | The IAM OIDC identity provider's URL is exactly `https://identity.anthropic.com/agents`, with the `/agents` path (AWS displays it without `https://`), and its audience list includes `sts.amazonaws.com`. |
| `AccessDenied` | The trust policy's condition keys start with `identity.anthropic.com/agents:`; the `aud` condition is `StringEquals` on `sts.amazonaws.com`; the `sub` condition matches the token's subject, either `StringEquals` on this agent's full subject or `StringLike` on `wimse://identity.anthropic.com/org/<your organization ID>/agent/*`. Before you add a full subject to the condition, check that it starts with your **Subject prefix**. `AccessDenied` also appears when the role was deleted or renamed. |
| Any other code | AWS's STS documentation describes it. If the two rows above check out, the token itself is fine. |
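
To compare your role against the `AccessDenied` row, this sketch builds a trust policy with those conditions. The function name, the account ID `111122223333`, and the organization ID are placeholders, and it assumes the standard `aws` partition.

```python
import json
from typing import Optional

PROVIDER = "identity.anthropic.com/agents"  # Issuer URL without https://


def trust_policy(account_id: str, org_id: str,
                 subjects: Optional[list] = None) -> dict:
    """Pin full subjects if given; otherwise accept the whole Subject prefix."""
    prefix = f"wimse://identity.anthropic.com/org/{org_id}/agent/"
    condition = {"StringEquals": {f"{PROVIDER}:aud": "sts.amazonaws.com"}}
    if subjects:
        if not all(s.startswith(prefix) for s in subjects):
            raise ValueError("subject outside your Subject prefix")
        condition["StringEquals"][f"{PROVIDER}:sub"] = subjects
    else:
        # The * wildcard only works with StringLike, not StringEquals.
        condition["StringLike"] = {f"{PROVIDER}:sub": prefix + "*"}
    return {
        "Version": "2012-10-17",
        "Statement": [{
            "Effect": "Allow",
            # Assumption: the standard aws partition.
            "Principal": {
                "Federated": f"arn:aws:iam::{account_id}:oidc-provider/{PROVIDER}"
            },
            "Action": "sts:AssumeRoleWithWebIdentity",
            "Condition": condition,
        }],
    }


# Placeholder IDs, for illustration only.
print(json.dumps(trust_policy("111122223333", "example-org"), indent=2))
```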

AWS credentials are reused for up to an hour for the same agent, so several threads' requests can appear under one CloudTrail session. A trust policy change doesn't affect credentials that Claude already has. Claude signs in again when they're about to expire, or within about five minutes if AWS keeps answering requests with 403.

### Google Cloud refuses the token exchange

**What you see**

Claude reports `injection failed` with HTTP 502. Google's token exchange rejected the token, or the service account impersonation that follows it was refused. The message doesn't say which check failed.

**What it means**

The workload identity pool's provider or attribute condition doesn't accept the token, the federated identity can't act as the service account you named, or a VPC Service Controls perimeter refused the request.

**How to resolve**

Google can record the reason in your Cloud Audit Logs. The Security Token Service API entry covers the token exchange, and, if you named a service account, the IAM Service Account Credentials API entry covers the impersonation. Both are Data Access audit logs, which Google keeps off by default, as described under [Verify the connection](/docs/claude-tag/admins/federated-access/gcp#verify-the-connection).

If a VPC Service Controls perimeter refused the request, the refusal is in the Policy Denied audit log of the project that holds the pool or the service account. To fix it, [add an ingress rule](/docs/claude-tag/admins/federated-access/gcp#allow-the-connection-through-a-vpc-service-controls-perimeter).

Google [doesn't log every refused exchange](https://docs.cloud.google.com/iam/docs/audit-logging/examples-workload-identity), so a missing entry doesn't mean that the token wasn't issued. If the logs don't show the reason, work through the checks in order. If every check passes, [contact Anthropic](#contact-anthropic).

| Check | What to confirm |
| :- | :- |
| Attribute condition | The provider's attribute condition accepts this token. A condition that lists full subjects must include this agent's subject. Before you add a full subject to the condition, check that it starts with your **Subject prefix**. A condition on your **Subject prefix**, `assertion.sub.startsWith("wimse://identity.anthropic.com/org/<your organization ID>/agent/")`, accepts every agent in your organization, as does `attribute.org == "<your organization ID>"` if you mapped `attribute.org` from `assertion.tenant`. Comparing the subject to the prefix with `==`, as in `assertion.sub == "wimse://identity.anthropic.com/org/<your organization ID>/agent/"`, never matches, because every subject continues past the prefix with an agent's ID. Use `startsWith` on the prefix, or `==` on a full subject. |
| Issuer, attribute mapping, and audience | The provider's issuer is `https://identity.anthropic.com/agents`, its attribute mapping sets `google.subject` to `assertion.sub` (and `attribute.org` to `assertion.tenant` if your condition or grants use it), and the **Workload identity provider** you entered in the console is the provider's full resource name, which is the token's audience. |
| Service account grant | If you named a service account, the federated identity holds a role on it that allows `iam.serviceAccounts.getAccessToken`, such as `roles/iam.workloadIdentityUser`. |
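
The condition forms in the **Attribute condition** row can be imitated in Python to see which ones accept a token. This doesn't run Google's evaluator; the IDs are hypothetical, and the sketch assumes `attribute.org` is mapped from `assertion.tenant`.

```python
# Hypothetical organization and agent IDs, for illustration only.
ORG = "example-org"
PREFIX = f"wimse://identity.anthropic.com/org/{ORG}/agent/"
assertion = {"sub": PREFIX + "cagt_example", "tenant": ORG}

# Assumption: attribute.org is mapped from assertion.tenant.
attribute = {"org": assertion["tenant"]}

results = {
    "startsWith on the prefix": assertion["sub"].startswith(PREFIX),
    "== on attribute.org": attribute["org"] == ORG,
    "== on the full subject": assertion["sub"] == PREFIX + "cagt_example",
    # Never true: every subject continues past the prefix with an agent ID.
    "== on the prefix": assertion["sub"] == PREFIX,
}
for form, accepted in results.items():
    print(f"{form}: {accepted}")
```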

### Your authorization server rejects the grant

**What you see**

Claude reports `injection failed` with HTTP 502, and your authorization server's log shows a `POST` to the token endpoint answered with a 4xx, typically `{"error":"invalid_grant"}`.

**What it means**

Your server didn't accept Claude's identity token as a JWT bearer assertion.

**How to resolve**

| Check | What to confirm |
| :- | :- |
| Grant shape | The token endpoint accepts `grant_type=urn:ietf:params:oauth:grant-type:jwt-bearer` with the token in `assertion`, plus `resource` and `scope` if you set them, as a form-encoded `POST` with `Accept: application/json`. No `client_id` or client secret is sent, so the endpoint must accept the grant without client authentication. |
| Audience | The token's `aud` is your authorization server's issuer identifier exactly as you entered it when connecting the server, or the token endpoint URL exactly as registered if you left the issuer identifier empty, as a one-element array. The **Audience** row of the **Connect an authorization server** dialog shows the value. |
| Issuer and keys | The same as for a gateway: issuer `https://identity.anthropic.com/agents`, keys from its discovery document, ES256 only. |
| Token type | Your server must accept both `oauth-wag+jwt` and `JWT` as the token's `typ` header. Some libraries reject `oauth-wag+jwt` unless you configure them to allow it. |
| Subject | Your server must accept only your own agents' full subjects, or at minimum require the **Subject prefix** shown in the **Connect an authorization server** dialog (or pin `iss` and `tenant`, which is the same check). The console's connection check doesn't run for token endpoints, so nothing tests this check for you. |
| Response | A JSON body with `access_token`, `expires_in`, and, if `token_type` is present, the value `Bearer`. An `expires_in` under 5 minutes or over 1 day, or a missing one, makes Claude exchange a fresh token on every request, which shows in your log as one grant per request. |

Claude doesn't read `error_description`, so put the detail in your server's log rather than in the response.
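
The grant shape, token type, and response checks might look like this on the server side. It's a partial sketch with hypothetical function names and a dummy assertion; it reads only the token's header, so your JWT library must still verify the signature, audience, issuer, expiry, and subject.

```python
import base64
import json
from urllib.parse import parse_qs, urlencode

GRANT_TYPE = "urn:ietf:params:oauth:grant-type:jwt-bearer"
ACCEPTED_TYP = {"oauth-wag+jwt", "JWT"}


def read_assertion(body: str) -> str:
    """Check the form body and token header. Doesn't verify the signature."""
    form = parse_qs(body)  # No client_id or client secret is required.
    if form.get("grant_type") != [GRANT_TYPE] or "assertion" not in form:
        raise ValueError("unexpected grant shape")
    assertion = form["assertion"][0]
    segment = assertion.split(".")[0]
    # JWT segments drop base64 padding, so restore it before decoding.
    header = json.loads(base64.urlsafe_b64decode(segment + "=" * (-len(segment) % 4)))
    if header.get("typ") not in ACCEPTED_TYP or header.get("alg") != "ES256":
        raise ValueError("unexpected token header")
    return assertion


def token_response(access_token: str, expires_in: int) -> str:
    """Build a response that avoids one grant per request."""
    if not 300 <= expires_in <= 86_400:  # 5 minutes to 1 day
        raise ValueError("expires_in outside 5 minutes to 1 day")
    return json.dumps({"access_token": access_token,
                       "token_type": "Bearer", "expires_in": expires_in})


# Dummy assertion: a real-shaped header with placeholder payload and signature.
raw = b'{"alg":"ES256","typ":"oauth-wag+jwt"}'
dummy = base64.urlsafe_b64encode(raw).rstrip(b"=").decode() + ".payload.signature"
body = urlencode({"grant_type": GRANT_TYPE, "assertion": dummy})
print(read_assertion(body) == dummy)  # True
```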

## Contact Anthropic

If no entry resolves the problem, contact your Anthropic account team and include:

* Your organization name and the channel where it happened
* The time of the failing request, with the time zone
* The error text Claude reported, including the HTTP status and the connection's name where the error shows one
* For a gateway, the line from your gateway's log; for AWS, the CloudTrail event; for Google Cloud, the audit log entry; for an authorization server, the request and response your server logged

Never send a token itself. Anthropic's logs record why a token was refused or not issued, and the time and connection name are enough to find the entry.
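
Logged requests and responses can contain tokens, so a redaction pass like this sketch may help before you share them. The function name, both patterns, and the sample line are assumptions and won't catch every credential format, so read the output before you send it.

```python
import re

# Assumption: a JWT is three base64url segments, and the first starts with "eyJ".
JWT = re.compile(r"eyJ[A-Za-z0-9_-]*\.[A-Za-z0-9_-]+\.[A-Za-z0-9_-]*")
# Assumption: issued access tokens appear as a JSON "access_token" field.
ACCESS_TOKEN = re.compile(r'("access_token"\s*:\s*)"[^"]*"')


def redact(text: str) -> str:
    """Replace JWTs and access_token values with a placeholder."""
    text = JWT.sub("[redacted]", text)
    return ACCESS_TOKEN.sub(r'\1"[redacted]"', text)


# Hypothetical line containing a dummy token.
print(redact("assertion=eyJhbGciOiJFUzI1NiJ9.eyJzdWIiOiJ4In0.c2ln&scope=read"))
```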

## Related resources

* [Federated agent access overview](/docs/claude-tag/admins/federated-access/overview): how the token works and which connection type to use
* [Connect a gateway](/docs/claude-tag/admins/federated-access/connect-a-gateway): the setup steps and the connection check in full
* [Identity token reference](/docs/claude-tag/admins/federated-access/token-reference): every claim, the lifetime, and key rotation
* [Limits](/docs/claude-tag/admins/federated-access/limits): counts, lengths, and lifetimes
* [Troubleshoot Claude Tag setup](/docs/claude-tag/admins/troubleshooting): errors outside federated agent access